# Absent is not zero

Reading missing data as a real value is the single most common way these skills
produce a confident wrong answer.

Every defect below shows up against a real connector, not against
fixtures, and the reason is structural: **fixtures are complete by
construction, and real data is full of holes.** A hole reads as good news unless
the skill is told otherwise.

---

## The shape of it

A field comes back empty, zero, truncated, or untracked. The skill reads that as
a fact about the business rather than a fact about the data. The resulting
answer is clean, confident, and wrong in the direction that hides the problem.
That is the worst direction to be wrong in, because nothing looks like it needs
checking.

| What the data did | What the skill concluded | What was true |
|---|---|---|
| Aging report truncated to top 10 | Receivables total USD 25,907 | USD 37,055, and the only 91-day debt was missing |
| P&L summary omitted expenses | Zero expenses, 100% gross margin | USD 984,591 of expenses in the rows below |
| Reply timestamp dated in the future | Hottest lead in the pipeline | Corrupt record, no recent contact at all |
| Activity date absent on a deal | Deal is fresh, pipeline is clean | Never touched by anyone, ever |
| Label search by ID returned nothing | No leads in the inbox | 201 real inquiries under that label |
| Inventory tracking off for a variant | Product nobody buys, never reorder | Best-selling coffee in the catalogue |
| Four older payrolls unprocessed | One payroll due | Four periods where nobody got paid |
| Revenue field returned `0.0` | Company earns nothing | Data provider has no figure for it |
| Processor balance `available: 0` | No money at this processor | USD 3,071 pending, landing in two days |

Nine instances, nine different connectors, one mistake.
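
A minimal sketch of how three rows of the table (the truncated aging report, the
P&L summary, and the processor balance) could be read without making that
mistake. The function names, the payload shapes, and the split of the expense
rows are hypothetical; only the totals and the `available` field come from the
table.

```python
from typing import Optional


def receivables_line(slice_total: int, truncated: bool,
                     book_total: Optional[int]) -> str:
    """Prefer an unconstrained total; otherwise label a truncated slice."""
    if book_total is not None:
        return f"Receivables total USD {book_total:,}"
    if truncated:
        return f"USD {slice_total:,} in the rows returned (partial, not a total)"
    return f"Receivables total USD {slice_total:,}"


def total_expenses(report: dict) -> Optional[int]:
    """Total the rows and ignore the summary. No rows means unknown, not zero."""
    rows = report.get("rows")  # hypothetical key
    if not rows:
        return None
    return sum(row["amount"] for row in rows)


def processor_line(balance: dict) -> str:
    """Report available and pending together, or admit the gap."""
    available = balance.get("available")
    pending = balance.get("pending")  # hypothetical key
    if available is None or pending is None:
        return "Processor balance incomplete, total unknown"
    return f"USD {available:,} available, USD {pending:,} pending"


# Hypothetical payload: the row split is invented, the sum matches the table.
pnl = {"summary": {"expenses": 0},
       "rows": [{"amount": 900_000}, {"amount": 84_591}]}

print(receivables_line(25_907, truncated=True, book_total=37_055))
# Receivables total USD 37,055
print(total_expenses(pnl))
# 984591
print(processor_line({"available": 0, "pending": 3_071}))
# USD 0 available, USD 3,071 pending
```

None of the three functions falls back to zero: each has a separate path for
"the data does not say".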

---

## The rule

**Before reporting any figure, ask what would make it look like this if the
business were fine, and what would make it look like this if the data were
broken. If you cannot tell the two apart, say so instead of picking one.**

Concretely, in order of how often it bites:

1. **A constrained or paginated call describes its own slice, never the whole.**
   Totals come from an unconstrained source (a balance-sheet line, a full count)
   or they are labelled as partial. Never present a top-N summary as a book total.

2. **A summary object is a convenience, not a source.** When a payload offers
   both a summary and the rows it was computed from, total the rows. Several
   connectors ship summaries that contradict their own rows.

3. **Zero and absent are different facts, and most APIs conflate them.** Given a
   revenue of `0.0`, an empty date, or a `null` count, decide whether a true zero
   or a missing value is more plausible. A company with no revenue is rare; a
   data provider with no figure is common. When zero is implausible, read it as
   unknown and say unknown.

4. **Empty is not fresh.** A record with no activity date has never been touched,
   which is the worst case rather than the healthiest. Date comparisons silently
   exclude empty fields, so the records in most trouble drop out of the very list
   built to find them. Rank an absent date as staler than the oldest real date,
   and give it its own label rather than an age.

5. **A date later than today is corrupt.** Recency scoring reads it as maximally
   recent, so bad records float to the top. Compare every date against today
   before scoring it, and treat anything in the future as empty.

6. **An empty result and a failed query look identical.** Cross-check before
   reporting that nothing was found: if a label search returns zero but the label
   itself reports messages, the query is wrong, not the mailbox. "No results" is a
   claim about the business and deserves the same scrutiny as any other.

7. **One count disagreeing with another is a finding, not a rounding error.**
   When two endpoints describe the same thing and differ by an order of
   magnitude, one of them is measuring something else. Say which you used and
   why, rather than picking silently.
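
Rules 4 to 6 are mechanical enough to sketch. This is one possible version,
assuming hypothetical deal records with `name` and `last_activity` fields and a
label count fetched separately from the search; the function names, deals, and
dates are invented for illustration.

```python
from datetime import date
from typing import Optional


def rank_stale(deals: list, today: date) -> list:
    """Return (name, label) pairs, most neglected first."""

    def usable(deal: dict) -> Optional[date]:
        # Rule 5: a future activity date is treated the same as an empty one.
        last = deal.get("last_activity")  # hypothetical field name
        return last if last is not None and last <= today else None

    def sort_key(deal: dict) -> tuple:
        # Rule 4: no usable date sorts ahead of even the oldest real date.
        last = usable(deal)
        return (0, date.min) if last is None else (1, last)

    def label(deal: dict) -> str:
        last = usable(deal)
        if last is not None:
            return f"{(today - last).days} days idle"
        if deal.get("last_activity") is None:
            return "never touched"
        return "corrupt future date"

    return [(d["name"], label(d)) for d in sorted(deals, key=sort_key)]


def check_search(results: int, label_count: Optional[int]) -> str:
    """Rule 6: only call a search empty when a second count agrees."""
    if results > 0:
        return "ok"
    if label_count is None:
        return "unverified"
    return "query suspect" if label_count > 0 else "confirmed empty"


# Invented records for illustration.
deals = [
    {"name": "A", "last_activity": date(2025, 5, 20)},
    {"name": "B", "last_activity": None},
    {"name": "C", "last_activity": date(2026, 1, 1)},
    {"name": "D", "last_activity": date(2025, 3, 1)},
]

for name, status in rank_stale(deals, today=date(2025, 6, 1)):
    print(name, status)
# B never touched
# C corrupt future date
# D 92 days idle
# A 12 days idle

print(check_search(results=0, label_count=201))
# query suspect
```

Sorting rather than filtering is the design choice that matters: a filter on
date would have dropped deals B and C from the list altogether.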

---

## Saying it well

The owner does not need the mechanism. They need to know which numbers to trust.

> *"Your books show USD 37,055 owed across 20 customers. One account, Pearl Street
> Bistro, is 91 days late at USD 467 — that is the only genuinely old debt."*

Not "receivables are USD 25,907," which was true of the slice and false of the
business.

> *"Shopify's inventory report shows far fewer units sold than its sales report,
> so tracking looks switched off on most variants. I used the sales figures for
> velocity and the inventory figures only for stock on hand."*

One sentence, and the owner knows exactly how much to trust the number.
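
A note like that can fall out of the comparison itself. A minimal sketch,
assuming both unit counts have already been fetched and taking a factor of 10 as
the order-of-magnitude threshold; the function names and unit counts are
hypothetical, and nothing here calls the Shopify API.

```python
def counts_disagree(a: int, b: int, factor: int = 10) -> bool:
    """True when one count is at least `factor` times the other (assumed cutoff)."""
    low, high = sorted((a, b))
    return high > 0 and high >= factor * low


def velocity_source(sales_units: int, inventory_units: int) -> tuple:
    """Use sales units for velocity, and attach a note when the reports diverge."""
    if not counts_disagree(sales_units, inventory_units):
        return sales_units, ""
    note = (
        f"Sales report shows {sales_units:,} units sold, inventory report shows "
        f"{inventory_units:,}. Sales figures used for velocity."
    )
    return sales_units, note


# Invented counts for illustration.
units, note = velocity_source(sales_units=1_200, inventory_units=90)
print(units)
# 1200
print(note)
# Sales report shows 1,200 units sold, inventory report shows 90. Sales figures used for velocity.
```

Returning the note together with the number makes it harder to report the figure
while dropping the caveat.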

When something genuinely cannot be determined, say that and stop. **A named gap
is useful. A fabricated zero is worse than silence**, because the owner acts on
it, and because these outputs get forwarded to banks, boards and accountants.
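
One way to name the gap at the point of output is sketched here. The function
and its `zero_is_plausible` flag are hypothetical; the assumption is that the
caller has already judged whether a zero makes sense for that field.

```python
from typing import Optional


def report_figure(label: str, value: Optional[float],
                  zero_is_plausible: bool) -> str:
    """Format a USD figure, or name the gap instead of printing a zero."""
    if value is None:
        return f"{label}: unknown (the source returned no value)"
    # zero_is_plausible is a hypothetical, per-field judgement made by the caller.
    if value == 0 and not zero_is_plausible:
        return f"{label}: unknown (the source returned an implausible zero)"
    return f"{label}: USD {value:,.0f}"


print(report_figure("Revenue", 0.0, zero_is_plausible=False))
# Revenue: unknown (the source returned an implausible zero)
print(report_figure("Receivables", 37_055, zero_is_plausible=True))
# Receivables: USD 37,055
```

The flag has no default on purpose, so every call site has to decide what a zero
would mean.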

---

## Connector-specific instances

The detail lives with the connector it belongs to:

- `quickbooks-report-traps.md`: summary objects contradicting their own rows
- `gmail-inbox-traps.md`: label queries, machine noise, and credentials
