# Artifact style — the house look

**Shared across the plugin.** One visual system so every page a skill produces
reads as the same product, not forty-six different ones. Read this before
building any HTML artifact; do not invent a new palette per skill.

**The point is not decoration.** These are back-office tools for a small
business owner — a call sheet, a cash snapshot, a reorder list. Polished and
legible beats flashy. No hero banners, no marketing gradients, no giant
mission statements. A ledger, not a landing page.

**Amounts follow the owner's currency.** Every figure a page shows carries
the business's ISO currency code (`GBP 1,240`, `AUD 18,400`), read from the
`## Business context` block per `shared/currency-and-locale.md`. The `USD`
figures in the examples below are illustrations of shape, not a default.
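
A minimal sketch of that figure shape. `formatAmount` and its
parameters are hypothetical names; `shared/currency-and-locale.md` remains
the authority on currency and locale.

```javascript
// Hypothetical helper: ISO code first, then the grouped amount.
function formatAmount(currencyCode, value, locale) {
  // No default currency: a missing code fails instead of silently becoming USD.
  if (!/^[A-Z]{3}$/.test(currencyCode ?? '')) {
    throw new Error('ISO currency code required');
  }
  const decimals = Number.isInteger(value) ? 0 : 2;
  const digits = new Intl.NumberFormat(locale, {
    minimumFractionDigits: decimals,
    maximumFractionDigits: decimals,
  }).format(value);
  return `${currencyCode} ${digits}`;
}

console.log(formatAmount('GBP', 1240, 'en-GB'));  // GBP 1,240
console.log(formatAmount('AUD', 18400, 'en-AU')); // AUD 18,400
console.log(formatAmount('USD', 0.5, 'en-US'));   // USD 0.50
```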

---

## When to use an artifact at all

Not every skill run needs one. Reach for a page when the output is something
the owner will **refer back to, print, hand to someone else, or paste from** —
a dashboard, a call sheet, a checklist, a set of recommendations with text to
copy. Skip it for a single number or a one-line answer; the chat reply is
the deliverable and a page around one sentence is noise.

**The artifact is additive, never a replacement.** The owner still gets the
short answer in chat. The page is where they go for the full picture.

**The owner's stored preference overrides the default.** Check the
`## Business context` block for an `Output preference` line (captured during
`smb-onboard`). Six values:

- `visual artifacts` (or absent) — the house-style artifact, the default.
- `docx` — deliver a DOCX document instead of the page, and say that is why.
- `md` — deliver a markdown file instead of the page, and say that is why.
- `notion` — create the deliverable as a Notion page via the Notion
  connector, in the owner's chosen workspace location, and say that is why.
  Page creation is a write: name the destination before creating, and never
  overwrite an existing page. If Notion is not connected this run, say so
  and fall back to the visual artifact — do not block the deliverable.
- `canva` — create the deliverable as a Canva Doc via the Canva connector.
  - Creation is two calls: `generate-design` with design type `doc`,
    verbatim on, and the full content in the query (it returns candidates,
    not a design), then `create-design-from-candidate` on the first
    candidate, which returns the design id and link that get handed back.
    Where the connector offers `create-design`, use it in place of that pair.
  - The policy is always a new design, never an edit of one that exists.
  - To name it, open a transaction with `read-design`, apply one
    `update_title` operation in `edit-design` (page title, business, date),
    and commit, so runs never collide.
  - A Canva Doc takes headings, paragraphs, bold, italics, and lists only.
    Turn each table into a list with one line per row, and leave charts,
    images, and links out.
  - Brand kit: the first time a skill delivers to Canva, run
    `list-brand-kits`, ask once which kit to apply (or none), and record the
    kit's name and id as the `Canva brand kit` line of the profile; later
    runs pass that id as `brand_kit_id` without asking.
  - If Canva is not connected this run, say so and fall back to the visual
    artifact; do not block the deliverable.
- `best for skill` — the skill decides per deliverable: a dashboard or
  screen renders as an artifact; anything that gets submitted, printed, or
  edited elsewhere (a proposal, an application narrative, a redline) ships
  as the document format the skill already names.
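
The `canva` table-to-list step might look like the sketch below. It assumes
the first column names the row and the other cells need their header
repeated to stay readable; `tableToList` and the line format are
hypothetical, not something the connector prescribes.

```javascript
// Hypothetical helper: flatten a table to one list line per row.
// Assumption: column 0 identifies the row, so it carries no header prefix.
function tableToList(headers, rows) {
  return rows
    .map(([first, ...rest]) => {
      const fields = rest.map((cell, i) => `${headers[i + 1]}: ${cell}`);
      // Semicolons separate fields because amounts already contain commas.
      return `- ${[first, ...fields].join('; ')}`;
    })
    .join('\n');
}

console.log(tableToList(
  ['Customer', 'Amount', 'Days overdue'],
  [['Corwin & Bay', 'USD 1,240', 14]],
));
// - Corwin & Bay; Amount: USD 1,240; Days overdue: 14
```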

A one-off request ("give me this as a Word doc") always wins over the stored
preference, for that run only.
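
The precedence (one-off request, then stored preference, then default, with
the connector fallback) can be sketched as one function. `resolveOutput`,
its fields, and the `connected` list are hypothetical names for values the
skill already has in hand.

```javascript
const DEFAULT_FORMAT = 'visual artifacts';
const NEEDS_CONNECTOR = new Set(['notion', 'canva']);

// Hypothetical helper. Assumption: `connected` lists this run's live connectors
// and `skillChoice` is the format the skill names for this deliverable.
function resolveOutput({ oneOff, stored, connected = [], skillChoice = DEFAULT_FORMAT }) {
  let format = oneOff ?? stored ?? DEFAULT_FORMAT;
  if (format === 'best for skill') format = skillChoice;
  // A missing connector never blocks delivery: fall back and say why.
  if (NEEDS_CONNECTOR.has(format) && !connected.includes(format)) {
    return { format: DEFAULT_FORMAT, notice: `${format} is not connected this run` };
  }
  return { format, notice: null };
}

console.log(resolveOutput({ oneOff: 'docx', stored: 'notion' }).format); // docx
console.log(resolveOutput({ stored: 'canva' }).format); // visual artifacts
```

The function only reads `stored`, which is what keeps a one-off request from
leaking into later runs.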

**One page, one deliverable — never hand over the HTML twice.** Building the
artifact may involve writing an HTML file first; that file is scaffolding, not
a deliverable. Publish the artifact and stop. Do not also surface the .html as
a downloadable file, attach it, or offer it alongside the page — an owner
handed both an artifact and an identical HTML download has to work out which
one is real, and the answer is always the artifact. The only file that ships
next to an artifact is a genuinely different format the skill already promises
(an XLSX workbook, a DOCX redline, a PDF packet). A second copy of the same
page in a different wrapper is not that.

---

## Brand tokens — house default, swappable per business

Every color and font below is a CSS custom property. **When the business's
own brand is known** (colors and logo pulled from their website during
`smb-onboard` and stored in the Website / Brand colors / Logo fields of the
session memory's `## Business context` block), override the palette tokens
with theirs and leave the semantic tokens alone. **When it is not known,**
the house default applies as-is. Either way, the component patterns below
never change; only the token values do.

**Stored brand applies to every artifact, automatically.** Once the
`## Business context` block carries Brand colors (and optionally a Logo),
every page any skill renders uses them — the owner customizes once at
onboarding and never per page. Capturing that brand is `smb-onboard`'s job
and it must stay frictionless: a pasted website link or a plain-words
description ("forest green and cream"), never a hex code, color picker, or
upload.

```css
:root {
  /* House default palette — override with brand colors when known */
  --ink: #17211F;        /* primary text, warm near-black */
  --paper: #F4F3EE;      /* page background, cool stone, not cream */
  --paper-raised: #FFFFFF; /* card surfaces sitting on --paper */
  --line: #DEDCD1;       /* hairline borders and rules */
  --accent: #0B6B5C;     /* primary accent — confident ledger-teal */
  --accent-soft: #E4EFEC; /* accent tint for pill backgrounds, highlights */
  --amber: #B9781F;      /* secondary accent — "review this" signal */
  --amber-soft: #F6EBDA;

  /* Semantic — separate from the accent, never repurposed for branding */
  --good: #2E7D4F;
  --good-soft: #E4F0E8;
  --warn: #B9781F;
  --warn-soft: #F6EBDA;
  --critical: #B3392C;
  --critical-soft: #FBEAE7;

  /* Type — override the family names when the business has its own */
  --font-display: 'Zilla Slab', Georgia, 'Times New Roman', serif;
  --font-body: 'Public Sans', -apple-system, BlinkMacSystemFont, sans-serif;
  --font-mono: 'IBM Plex Mono', 'SF Mono', Consolas, monospace;
}

@media (prefers-color-scheme: dark) {
  :root:not([data-theme="light"]) {
    --ink: #EDEAE2;
    --paper: #14201C;
    --paper-raised: #1B2A25;
    --line: #2C3A34;
    --accent: #4FBFA5;
    --accent-soft: #1E332C;
    --amber: #E0A559;
    --amber-soft: #362A16;
    --good: #6FCB94;
    --good-soft: #1D3226;
    --warn: #E0A559;
    --warn-soft: #362A16;
    --critical: #E37B6B;
    --critical-soft: #3A211C;
  }
}

:root[data-theme="dark"] {
  --ink: #EDEAE2;
  --paper: #14201C;
  --paper-raised: #1B2A25;
  --line: #2C3A34;
  --accent: #4FBFA5;
  --accent-soft: #1E332C;
  --amber: #E0A559;
  --amber-soft: #362A16;
  --good: #6FCB94;
  --good-soft: #1D3226;
  --warn: #E0A559;
  --warn-soft: #362A16;
  --critical: #E37B6B;
  --critical-soft: #3A211C;
}
```
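
One way to apply a stored brand is to append an override stylesheet after
the tokens above. This is a sketch: `brandOverrideCss`, the `light`/`dark`
input shape, and the sample hex values are assumptions, not stored data.

```javascript
// Palette tokens only; semantic tokens (--good, --warn, --critical) are excluded.
const BRANDABLE = new Set([
  '--ink', '--paper', '--paper-raised', '--line',
  '--accent', '--accent-soft', '--amber', '--amber-soft',
]);

// Turn a token map into declarations, dropping anything not brandable.
function declarations(tokens) {
  return Object.entries(tokens)
    .filter(([name]) => BRANDABLE.has(name))
    .map(([name, value]) => `${name}: ${value};`)
    .join(' ');
}

// Hypothetical helper: mirrors the three-block structure of the house tokens.
function brandOverrideCss({ light = {}, dark = {} }) {
  const rules = [];
  const lightDecls = declarations(light);
  const darkDecls = declarations(dark);
  if (lightDecls) rules.push(`:root { ${lightDecls} }`);
  if (darkDecls) {
    rules.push(`@media (prefers-color-scheme: dark) { :root:not([data-theme="light"]) { ${darkDecls} } }`);
    rules.push(`:root[data-theme="dark"] { ${darkDecls} }`);
  }
  return rules.join('\n');
}

// Illustrative values: --good is dropped because it is semantic.
console.log(brandOverrideCss({ light: { '--accent': '#1F4D3A', '--good': '#00FF00' } }));
// :root { --accent: #1F4D3A; }
```

Both dark selectors are more specific than bare `:root`, so a light-only
override leaves dark mode on the house palette. Pass `dark` values to carry
the brand into both themes.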

**Fonts load from Google Fonts** — the one host the Artifact sandbox allows:

```html
<link rel="preconnect" href="https://fonts.googleapis.com">
<link href="https://fonts.googleapis.com/css2?family=Zilla+Slab:wght@500;600&family=Public+Sans:wght@400;500;600&family=IBM+Plex+Mono:wght@500&display=swap" rel="stylesheet">
```

If the business's own brand font isn't on Google Fonts, keep the house
default rather than fighting the sandbox's Content Security Policy (CSP). A
font that loads beats one that silently fails to.

**Extracting brand tokens during onboarding.** When `smb-onboard` reads the
business's website (see that skill's workflow), pull the dominant
background/accent colors and any font-family the site declares. Show the
owner what was found — *"Your site uses a deep green and a slab serif —
want your reports to match?"* — and only apply it on a yes. Store the
resolved values in the `## Business context` block (Brand colors / Logo
fields, adding a Brand font line when a usable font-family was found) so
every skill's artifact reads the same tokens without re-deriving them.
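
A rough first pass at that extraction, assuming the site's CSS is already in
hand as text. It treats frequency of hex literals as a stand-in for
"dominant", which is a simplification; `candidateColors` and
`firstFontFamily` are hypothetical names.

```javascript
// Hypothetical helper: most frequent 3- or 6-digit hex colors, normalized to 6.
// Assumption: frequency approximates dominance; rgb(), hsl(), and names are ignored.
function candidateColors(css, limit = 3) {
  const counts = new Map();
  for (const [hex] of css.matchAll(/#(?:[0-9a-f]{6}|[0-9a-f]{3})\b/gi)) {
    let value = hex.slice(1).toLowerCase();
    if (value.length === 3) value = [...value].map((c) => c + c).join('');
    counts.set(value, (counts.get(value) ?? 0) + 1);
  }
  return [...counts]
    .sort((a, b) => b[1] - a[1])
    .slice(0, limit)
    .map(([value]) => `#${value}`);
}

// Hypothetical helper: first name in the first font-family declaration, unquoted.
function firstFontFamily(css) {
  const match = css.match(/font-family\s*:\s*([^;}]+)/i);
  return match ? match[1].split(',')[0].trim().replace(/^['"]|['"]$/g, '') : null;
}

// Illustrative input, not a real site.
const siteCss = 'h1{color:#1f4d3a;font-family:"Zilla Slab",serif} a{color:#1F4D3A} body{background:#fff}';
console.log(candidateColors(siteCss), firstFontFamily(siteCss));
```

An id selector such as `#add` also matches the hex pattern, which is one more
reason the result is a suggestion to show the owner, not a value to apply.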

---

## Type

- **Display** (`--font-display`) for page titles and section headers only.
  Weight 600, `text-wrap: balance`, never for body copy.
- **Body** (`--font-body`) for everything read as prose.
- **Mono** (`--font-mono`) for every number that sits in a column — currency,
  counts, dates in a table. Pair with `font-variant-numeric: tabular-nums`.

Keep a type scale and stay on it:

```css
:root {
  --text-xs: 0.75rem;   --text-sm: 0.875rem;  --text-base: 1rem;
  --text-lg: 1.125rem;  --text-xl: 1.375rem;  --text-2xl: 1.75rem;
  --text-3xl: 2.25rem;  /* the one big number on a dashboard, sparingly */
}
```

---

## Layout — the ledger-card pattern

Content sits in bordered panels: `--paper-raised` on `--paper`, a
`1px solid var(--line)` border, and `border-radius: 6px` (a slight,
deliberate radius, not `rounded-lg` everywhere by default). Panels stack
with `gap`, not margin. Wide tables get their own `overflow-x: auto` wrapper
so the page never scrolls sideways.

```css
.panel {
  background: var(--paper-raised);
  border: 1px solid var(--line);
  border-radius: 6px;
  padding: 1.5rem;
}
.page {
  display: flex;
  flex-direction: column;
  gap: 1.25rem;
  max-width: 840px;
  margin: 0 auto;
  padding: 2rem 1.5rem;
}
.table-scroll {
  overflow-x: auto; /* wide tables scroll here, not the page */
}
```

---

## Components

### Header

Every artifact opens the same way: business name (or plugin name if none is
known yet), the page's job in one line, and when it was generated. No hero,
no illustration.

```html
<header class="page-header">
  <div class="brand-mark">RM</div>
  <div>
    <h1>Cash Flow Snapshot</h1>
    <p class="meta">Ridgeline Mechanical · Generated Aug 21, 2026</p>
  </div>
</header>
```

`.brand-mark` is a two-letter monogram in `--accent-soft` background,
`--accent` text, `--font-display` — the same shape on every page, initials
drawn from the business name.
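
A minimal sketch of drawing those initials. `monogram` is a hypothetical
name, and two choices are assumptions: symbols such as `&` are skipped, and a
one-word name contributes its first two letters.

```javascript
// Hypothetical helper: two-letter monogram from a business name.
function monogram(name) {
  // Keep only words that start with a letter or digit, so "&" is skipped.
  const words = name.split(/\s+/).filter((w) => /^[\p{L}\p{N}]/u.test(w));
  // Assumption: a single word supplies its first two characters.
  const letters = words.length >= 2
    ? [...words[0]][0] + [...words[1]][0]
    : [...(words[0] ?? '')].slice(0, 2).join('');
  return letters.toUpperCase();
}

console.log(monogram('Ridgeline Mechanical')); // RM
console.log(monogram('Corwin & Bay'));         // CB
```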

### Stat tile

The one number that matters, large, with a plain-English line under it, not
just a label.

```html
<div class="stat-tile">
  <div class="stat-figure">USD 18,240</div>
  <div class="stat-label">Cash on hand</div>
  <p class="stat-context">About 11 weeks of runway at current burn.</p>
</div>
```

`.stat-figure` uses `--font-mono`, `--text-3xl`, `tabular-nums`. The context
line is what makes it useful — a number alone is not an answer.
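
The context line can be computed from the same data as the figure. In this
sketch, `runwayContext`, the weekly burn of 1,650, and the wording for a
business that is not burning cash are all assumptions for illustration.

```javascript
// Hypothetical helper: runway in weeks = cash on hand / weekly net burn.
function runwayContext(cash, weeklyBurn) {
  // Assumed wording: with no net burn there is no runway to count down.
  if (weeklyBurn <= 0) return 'Cash is holding steady or growing.';
  // Round down so the line never overstates runway.
  const weeks = Math.floor(cash / weeklyBurn);
  return `About ${weeks} ${weeks === 1 ? 'week' : 'weeks'} of runway at current burn.`;
}

// 1650 is an illustrative burn figure.
console.log(runwayContext(18240, 1650)); // About 11 weeks of runway at current burn.
```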

### Status pill

A small stamp-like tag, not a rounded pill-shaped badge — rectangular with a
slight radius, uppercase, letter-spaced. Semantic colors only.

```html
<span class="status status--good">On track</span>
<span class="status status--warn">Review</span>
<span class="status status--critical">Overdue</span>
```

```css
.status {
  display: inline-block;
  padding: 0.15rem 0.55rem;
  border-radius: 3px;
  font: 600 var(--text-xs) var(--font-body);
  text-transform: uppercase;
  letter-spacing: 0.04em;
}
.status--good { background: var(--good-soft); color: var(--good); }
.status--warn { background: var(--warn-soft); color: var(--warn); }
.status--critical { background: var(--critical-soft); color: var(--critical); }
```

### Table

Hairline row dividers, no heavy grid. Number cells take the `num` class and
are right-aligned in `--font-mono`. Wrap the table in `.table-scroll` so a
wide one scrolls inside its own box.

```html
<div class="table-scroll">
  <table>
    <thead><tr><th>Customer</th><th>Amount</th><th>Days overdue</th></tr></thead>
    <tbody>
      <tr><td>Corwin &amp; Bay</td><td class="num">USD 1,240</td><td class="num">14</td></tr>
    </tbody>
  </table>
</div>
```
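
Customer names come from the owner's data and can contain `&` or `<`, so
rows built in code need escaping. A sketch, where `escapeHtml`, `tableRow`,
and the list of numeric column indexes are hypothetical:

```javascript
// Hypothetical helper: escape the characters that are special in HTML text.
function escapeHtml(value) {
  const map = { '&': '&amp;', '<': '&lt;', '>': '&gt;', '"': '&quot;' };
  return String(value).replace(/[&<>"]/g, (c) => map[c]);
}

// Hypothetical helper. Assumption: the caller says which columns are numeric,
// because a formatted amount such as "USD 1,240" is a string.
function tableRow(cells, numericColumns = []) {
  const tds = cells.map((cell, i) => {
    const cls = numericColumns.includes(i) ? ' class="num"' : '';
    return `<td${cls}>${escapeHtml(cell)}</td>`;
  });
  return `<tr>${tds.join('')}</tr>`;
}

console.log(tableRow(['Corwin & Bay', 'USD 1,240', 14], [1, 2]));
```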

### Copy block

For text the owner is meant to paste elsewhere — an SEO fix, an email draft,
a job post. The button copies via the Clipboard API and falls back to
selecting the text for a manual copy if the sandbox blocks it. Test both
paths; do not assume the API always works.

```html
<div class="copy-block">
  <button type="button" class="copy-btn" onclick="copyBlock(this)">Copy</button>
  <pre>Add this to your homepage title tag: "Ridgeline Mechanical — Same-Day HVAC Repair, Denver Metro"</pre>
</div>
<script>
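function copyBlock(btn) {
  // The text to copy is the element right after the button.
  const text = btn.nextElementSibling.textContent;
  // Confirm the copy, then restore the label after 1.5 seconds.
  const done = () => { btn.textContent = 'Copied'; setTimeout(() => btn.textContent = 'Copy', 1500); };
  if (navigator.clipboard?.writeText) {
    // writeText rejects when clipboard access is denied.
    navigator.clipboard.writeText(text).then(done).catch(() => fallbackSelect(btn));
  } else {
    fallbackSelect(btn);
  }
}
// Select the text so the owner can copy it with the keyboard.
function fallbackSelect(btn) {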
  const range = document.createRange();
  range.selectNodeContents(btn.nextElementSibling);
  const sel = window.getSelection();
  sel.removeAllRanges();
  sel.addRange(range);
  btn.textContent = 'Selected — press Cmd/Ctrl+C';
}
</script>
```

### Checklist with progress

For a close process or an onboarding step list. Count derives from the
items, never hand-typed, so it can't drift out of sync.

```html
<div class="checklist">
  <p class="checklist-progress">3 of 9 done</p>
  <label><input type="checkbox" checked disabled> Bank feed reconciled</label>
  <label><input type="checkbox" disabled> Payroll posted</label>
</div>
```
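
Because the checkboxes are disabled, the count can be derived once, when the
markup is built. A minimal sketch, assuming each item is a hypothetical
`{ label, done }` object; `renderChecklist` is also a hypothetical name.

```javascript
// Hypothetical helper: the progress line and the items come from one array.
function renderChecklist(items) {
  const escape = (s) => s.replace(/&/g, '&amp;').replace(/</g, '&lt;');
  const doneCount = items.filter((item) => item.done).length;
  const rows = items.map((item) =>
    `  <label><input type="checkbox"${item.done ? ' checked' : ''} disabled> ${escape(item.label)}</label>`);
  return [
    '<div class="checklist">',
    `  <p class="checklist-progress">${doneCount} of ${items.length} done</p>`,
    ...rows,
    '</div>',
  ].join('\n');
}

console.log(renderChecklist([
  { label: 'Bank feed reconciled', done: true },
  { label: 'Payroll posted', done: false },
]));
```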

### Footer

Every artifact ends the same way — quiet, small, `--text-xs`, `--line`
colored:

```html
<footer class="page-footer">Generated by <strong>Cash Flow Snapshot</strong> — Small Business</footer>
```

---

## Both themes, always

Follow the token structure above exactly: bare `:root` for light, the
`prefers-color-scheme` media query guarded by `:not([data-theme="light"])`,
and `:root[data-theme="dark"]` repeating the same values so an explicit
toggle wins either direction. Every component reads colors from the tokens —
never a literal hex in a component rule — so a single override point (brand
colors, or the dark-mode block) recolors the whole page correctly.
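
The no-literal-hex rule can be spot-checked before publishing. This sketch
uses a regular expression rather than a real CSS parser, so treat hits as
leads; `findLiteralHex` is a hypothetical name.

```javascript
// Hypothetical check: list declarations that use a hex color directly.
// Assumption: hex values belong only in custom properties (names starting with --).
function findLiteralHex(css) {
  const noComments = css.replace(/\/\*[\s\S]*?\*\//g, '');
  const hits = [];
  // The lookahead requires ; or } so selectors and media queries do not match.
  for (const [, prop, value] of noComments.matchAll(/([\w-]+)\s*:\s*([^;{}]+)(?=[;}])/g)) {
    if (!prop.startsWith('--') && /#[0-9a-f]{3,8}\b/i.test(value)) {
      hits.push(`${prop}: ${value.trim()}`);
    }
  }
  return hits;
}

const pageCss = ':root { --ink: #17211F; } .panel { color: var(--ink); border: 1px solid #DEDCD1; }';
console.log(findLiteralHex(pageCss)); // flags only the border declaration
```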

---

## What not to do

- **Do not deliver the page twice.** Publish the artifact; never also hand
  over the same content as a downloadable .html file. One page, one
  deliverable.
- **Do not invent a new palette per skill.** Every artifact uses these tokens.
  A one-off look defeats the entire point of a house style.
- **Do not add a hero, an illustration, or marketing copy.** These are
  operating tools, not pitches.
- **Do not skip dark mode.** Half the checklist above exists to prevent an
  unreadable page in the other theme.
- **Do not assume the clipboard API works.** The sandbox can block it —
  test, and ship the fallback.
- **Do not let this guide bloat SKILL.md files.** A skill's delivery step is
  one line: "Render the result using the house artifact style
  (`../../shared/artifact-style.md`)," with the specific components named.
  All the CSS and component detail stays in this one file.

---

## Reference build

`reference/artifact-example.html` in this directory is a complete working
page that uses every component above; copy structure from it directly.
One caveat when copying: the example is a standalone file with a full
doctype/head/body skeleton so it opens in a browser. When the publishing
surface wraps content in its own document skeleton (the Artifact tool does),
copy only the styles and the body content — never the doctype, html, head,
or body tags themselves.
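
That trimming step can be sketched as below. `toFragment` is a hypothetical
name, keeping the font `<link>` tags along with the styles is an assumption,
and the regular expressions expect one well-formed `head` and `body`.

```javascript
// Hypothetical helper: standalone page in, skeleton-free fragment out.
function toFragment(html) {
  // \b keeps <head> from matching <header>.
  const head = html.match(/<head\b[^>]*>([\s\S]*?)<\/head>/i)?.[1] ?? '';
  const body = html.match(/<body\b[^>]*>([\s\S]*)<\/body>/i)?.[1] ?? '';
  // Assumption: <link> tags carry the fonts, so they travel with <style>.
  const styles = head.match(/<link\b[^>]*>|<style\b[^>]*>[\s\S]*?<\/style>/gi) ?? [];
  return [...styles, body.trim()].join('\n');
}

// Illustrative input, not the reference file itself.
const standalone = '<!doctype html><html><head><title>Demo</title>' +
  '<style>.page{gap:1rem}</style></head>' +
  '<body><header class="page-header">Hi</header></body></html>';
console.log(toFragment(standalone));
```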
