# Chain seams

Every defect here shows up only when a **command** runs end to end. None of them
exists inside any single skill, which is the point. A chain is not its steps. It
is the joins between them, and the joins are where the wrong answers live.

Three shapes, in the order they bite, then one tool-specific trap.

---

## 1. Two skills, two universes, one number

A chain hands a figure from Step 1 into Step 2 so "both halves steer by one
number." That instruction is right when both halves measure the same thing and
catastrophic when they do not.

Same quarter, same business:

| Source | Q2 2026 revenue |
|---|---|
| QuickBooks P&L — the whole company | USD 971,794 |
| Shopify — the online store | USD 23,653 |

Shopify is **2.4%** of the business. A roaster with four cafés and a wholesale
book sells almost nothing online, and that is normal, not broken.

Now hand the QuickBooks figure to a growth skill and ask it for marketing
return. Ad spend gets divided into USD 971,794 of revenue that the ads could not
possibly have produced. A campaign returning a real 4.7× reports **194×**. The
number is enormous, flattering, and completely fictional — and it is the number
the owner uses to decide next quarter's budget.
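
The arithmetic shows where the distortion comes from. The ad spend is not stated
above, so USD 5,000 is an assumed figure, chosen only because it reproduces both
quoted multiples. The sketch also assumes all online revenue is credited to the
ads.

$$
% Assumption: ad spend of USD 5,000 is illustrative, not taken from the books.
\text{real} = \frac{23{,}653}{5{,}000} \approx 4.7,
\qquad
\text{reported} = \frac{971{,}794}{5{,}000} \approx 194,
\qquad
\frac{\text{reported}}{\text{real}} = \frac{971{,}794}{23{,}653} \approx 41
$$

Spend cancels out of the last ratio, so the overstatement is roughly 41-fold
whatever the campaign cost.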

**The rule.** A total may be passed down as *context*. It must never become the
numerator or the denominator of a ratio computed by a skill that measures a
narrower universe. Every rate (return on spend, conversion, revenue per channel,
share of product) is computed against the base that channel can actually touch,
and the output names both that base and the total:

> *"Online revenue was USD 23,653 of the quarter's USD 971,794. Ad return below is
> against the online figure, because that is the only revenue these campaigns
> could reach."*

One sentence, and a board reads the number correctly.
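
A minimal sketch of that rule, assuming the skill receives both revenue figures.
The names `ad_return` and `AdReturn` are hypothetical, and the USD 5,000 spend is
an assumed value for illustration.

```python
from typing import NamedTuple


class AdReturn(NamedTuple):
    """Hypothetical result: the multiple plus the sentence that labels it."""
    ratio: float
    note: str


def ad_return(spend: float, online_revenue: float, total_revenue: float) -> AdReturn:
    """Hypothetical helper: return on ad spend against the reachable base."""
    if spend <= 0:
        raise ValueError("ad spend must be positive")
    # Only the revenue the campaigns could reach enters the arithmetic.
    ratio = online_revenue / spend
    # The company total appears in the sentence and nowhere else.
    note = (
        f"Online revenue was USD {online_revenue:,.0f} of the quarter's "
        f"USD {total_revenue:,.0f}. Ad return below is against the online "
        "figure, because that is the only revenue these campaigns could reach."
    )
    return AdReturn(ratio, note)


# Assumption: USD 5,000 of spend is illustrative.
result = ad_return(spend=5_000, online_revenue=23_653, total_revenue=971_794)
print(result.note)
print(f"{result.ratio:.1f}x")  # prints "4.7x"
```

Returning the ratio and its sentence together makes it harder to print one
without the other.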

**The tell.** A ratio that comes out an order of magnitude better than anything
in the industry has a right to be. Before reporting it, check what went into
both the top and the bottom.

---

## 2. A cadence nobody set

Nine skills offer to make something recurring. `/report-pack` confirms it out
loud: *"Saved. This runs the first Monday of each month."*

Nothing runs. **There is no scheduler in this plugin.** No skill defines one, no
runtime primitive is named, and saving the word "weekly" into a report
definition stores a string — it does not wake anything up on a Monday.

The failure is silent and slow. The owner says yes, hears "saved," and stops
producing the report by hand because it is handled now. Nothing arrives. They
assume they missed it, then assume the plugin is broken, and they are right.
`/report-pack` names this exact failure in its own text — *"a silent Monday reads
as the plugin being broken, and the owner stops expecting it"* — and then causes
it.

**The rule.** Never tell an owner a schedule is set unless something was
actually scheduled.

- **Where the runtime provides real scheduled tasks**, create one, and confirm
  with what it will do and when: *"Set. Monday 7am, and it will land in this
  chat."*
- **Where it does not**, say so plainly and offer the honest substitute — a
  recurring calendar block that reminds them to run it, which takes one line and
  actually fires:

  > *"I can't run this on my own on a Monday. Want a recurring 7am Monday block
  > on your calendar that says 'run the report pack'? Then it's one message from
  > you and thirty seconds from me."*

- **Save the definition either way.** That part does work, and it is what makes
  the rerun cost nothing — see `report-builder`'s saved-reports pattern, which
  also handles the read-only-folder case honestly.
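
The three cases can be sketched as one branch. Everything named here is
hypothetical: `save` and `schedule` stand in for whatever the runtime provides,
`schedule` is assumed to return `True` only when a task really exists, and the
read-only-folder case is left out.

```python
from typing import Callable, Dict, List, Optional

Definition = Dict[str, str]  # assumed shape: {"name": ..., "when": ...}


def set_cadence(
    definition: Definition,
    save: Callable[[Definition], None],
    schedule: Optional[Callable[[Definition], bool]] = None,
) -> str:
    """Hypothetical helper: return the message the owner should hear."""
    # The definition is saved on every path, scheduler or not.
    save(definition)
    # "Set" is only said after a scheduler reports that it created the task.
    if schedule is not None and schedule(definition):
        return f"Set. {definition['when']}, and it will land in this chat."
    # No scheduler, or it declined: say so and offer the calendar block.
    return (
        "I can't run this on my own. Want a recurring "
        f"{definition['when']} block on your calendar that says "
        f"'run the {definition['name']}'?"
    )


saved: List[Definition] = []
pack = {"name": "report pack", "when": "Monday 7am"}
print(set_cadence(pack, saved.append))  # no scheduler: offers the calendar block
```

The confirmation depends on the scheduler's answer, not on the save, so a stored
string alone can never produce the word "Set."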

A cadence the owner has to trigger is a real product. A cadence that was
confirmed but never set is a broken promise with a two-week fuse.

---

## 3. Times that are wrong by hours

No skill in this plugin has any rule about time zones, yet briefs, invites and
reminders all print times.

One calendar shows why that is not survivable. Every event carries an
offset of **-04:00** — Eastern — while its own `timeZone` field says
**America/Los_Angeles**, and the calendar's default zone is
**America/New_York**. The business is in **Portland**. Three signals, three
different answers, on every event.

An 11:00 in that payload is 08:00 in Portland. A brief that prints the wall
clock is **three hours wrong**, and wrong in the direction that makes the owner
late.

Reading a summary at the wrong hour is embarrassing. The same bug on an outward
action is not recoverable: `hiring-screener` sends interview invitations, and
`lead-triage` blocks call time. A
candidate given the wrong interview hour is a candidate lost, and no apology
fixes it.

**The rule.**

1. **Establish the owner's zone once and remember it.** Ask if it is not known.
   Never infer it from the calendar's default — that is the zone the account was
   created in, not where the business is.
2. **Trust the offset in the timestamp, never the wall-clock digits.** The
   offset is unambiguous; a `timeZone` label sitting beside a contradicting
   offset is an artifact and loses.
3. **Convert into the owner's zone and print the zone** whenever anything is
   outward-facing or the meeting has attendees: "9:00am PT."
4. **When the signals disagree, say so rather than picking.** *"Your calendar
   stores these as Eastern but is labelled Pacific — I've read them as 8:00am
   Portland time. Worth a look."* A named contradiction takes ten seconds to
   check. A silent guess costs a meeting.
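
Rules 2 to 4 might look like this in code. `read_event_time` and the event date
are hypothetical, the timestamp is assumed to be ISO 8601, and a fixed -07:00
offset stands in for America/Los_Angeles so the sketch runs without a time zone
database.

```python
from datetime import datetime, timedelta, timezone, tzinfo
from typing import Tuple

# Assumption: fixed Pacific daylight offset, valid only while DST is in effect.
PACIFIC = timezone(timedelta(hours=-7), "PDT")


def read_event_time(
    stamp: str, labelled_zone: tzinfo, owner_zone: tzinfo
) -> Tuple[str, bool]:
    """Hypothetical helper: (printable owner-local time, signals disagree?)."""
    instant = datetime.fromisoformat(stamp)
    if instant.utcoffset() is None:
        raise ValueError("timestamp has no offset; ask instead of guessing")
    # Rule 2: the offset fixes the instant. Rule 3: convert and name the zone.
    local = instant.astimezone(owner_zone)
    hour = local.hour % 12 or 12
    suffix = "am" if local.hour < 12 else "pm"
    text = f"{hour}:{local.minute:02d}{suffix} {local.tzname()}"
    # Rule 4: flag a label whose offset at this instant contradicts the stamp.
    disagree = instant.astimezone(labelled_zone).utcoffset() != instant.utcoffset()
    return text, disagree


# Hypothetical event: stored at -04:00, labelled Pacific, owner in Portland.
text, disagree = read_event_time("2026-05-12T11:00:00-04:00", PACIFIC, PACIFIC)
print(text, disagree)  # prints "8:00am PDT True"
```

Real code would pass `zoneinfo.ZoneInfo("America/Los_Angeles")` instead of the
fixed offset, so the conversion stays right across daylight-saving changes.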

---

## The shared shape

The same mistake as `absent-is-not-zero.md`, one level up. There, a hole in the
data was read as a fact about the business. Here, a figure that is true in one
skill's world is carried into another's and read as true there too.

**Before passing anything across a seam, ask what it measured — and whether the
skill receiving it measures the same thing.** When the answer is no, the value
still crosses, but it crosses as labelled context, never as an input to
arithmetic.
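
One way to make that mechanical is to let the type carry it. In this sketch
`Figure`, `Context`, `cross_seam` and the universe labels are all hypothetical,
and "the same thing" is simplified to an exact match between labels.

```python
from dataclasses import dataclass
from typing import Union


@dataclass(frozen=True)
class Figure:
    """Hypothetical: a number tagged with the universe it measured."""
    label: str
    value: float
    universe: str


@dataclass(frozen=True)
class Context:
    """Hypothetical: display text only, with no arithmetic operators defined."""
    text: str


def cross_seam(figure: Figure, receiver_universe: str) -> Union[float, Context]:
    # Assumption: equal labels mean both skills measure the same thing.
    if figure.universe == receiver_universe:
        return figure.value
    # Different universe: the value crosses as a labelled string.
    return Context(f"{figure.label} ({figure.universe}): {figure.value:,.0f}")


total = Figure("Q2 2026 revenue, USD", 971_794, "whole company")
online = Figure("Q2 2026 revenue, USD", 23_653, "online store")
usable = cross_seam(online, "online store")   # a plain number
labelled = cross_seam(total, "online store")  # a Context, safe only to print
```

Dividing by or into `labelled` raises a `TypeError`, so the mistake fails loudly
at the seam instead of reaching the owner as a flattering number.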

---

## A scheduling tool that reports a busy day as free

`suggest_time` can report a day as available when it has a real conflict on it.
Anything that trusts that answer would propose, or book, a slot straight over an
existing meeting, and the owner would not find out until they were
double-booked.

**Never propose or book a time on a suggestion tool's answer alone.** Read the
actual events for the candidate day, confirm the window is clear, and only then
put the time in front of the owner. This sits on top of the time zone rule above,
not instead of it: resolve the hour by offset first, then verify the slot is
genuinely free.
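
A minimal sketch of that check, assuming both the suggestions and the day's
events arrive as `(start, end)` pairs of ISO 8601 strings with offsets. The
helper names and the sample times are hypothetical, and the real output shape of
`suggest_time` may differ.

```python
from datetime import datetime
from typing import List, Tuple

Span = Tuple[str, str]  # assumed shape: (start, end), each with an offset


def parse(stamp: str) -> datetime:
    """Resolve the hour by offset first; refuse timestamps without one."""
    instant = datetime.fromisoformat(stamp)
    if instant.utcoffset() is None:
        raise ValueError("timestamp has no offset")
    return instant


def verified_slots(suggested: List[Span], events: List[Span]) -> List[Span]:
    """Hypothetical helper: keep suggestions that overlap no actual event."""
    busy = [(parse(start), parse(end)) for start, end in events]
    clear = []
    for slot in suggested:
        start, end = parse(slot[0]), parse(slot[1])
        # Half-open intervals: back-to-back meetings do not count as overlap.
        if all(end <= b_start or b_end <= start for b_start, b_end in busy):
            clear.append(slot)
    return clear


# Hypothetical day: 11:00-12:00 at -04:00 is 08:00-09:00 at -07:00.
events = [("2026-05-12T11:00:00-04:00", "2026-05-12T12:00:00-04:00")]
suggested = [
    ("2026-05-12T08:30:00-07:00", "2026-05-12T09:00:00-07:00"),  # overlaps
    ("2026-05-12T11:00:00-07:00", "2026-05-12T11:30:00-07:00"),  # clear
]
safe = verified_slots(suggested, events)
```

Offset-aware values compare as instants, so the 08:30 slot is rejected even
though its wall-clock digits never touch the event's 11:00 to 12:00.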
