# Connector call shapes: parameters that are easy to get wrong

**Shared across the plugin.** Each row below is a call that fails on the
obvious shape and works with the right one. None is a bug; each is a shape
the connector requires and the tool description does not make obvious. Read
a connector's rows before the first call to it.

**Before any row: which entry to call.** A connector can be registered twice:
the owner's own entry and the plugin's manifest copy (`small-business:<manifest
key>`, tools prefixed `mcp__plugin_small-business_`). Call whichever is
authorized, and the owner's entry if both are. If the plugin copy refuses a
call while the owner's entry is live, the connector is still connected, so the
refusal is no reason to take a skill's degradation path or ask for exports.
The rule is in `connector-neutrality.md`, "One connector, two registrations".
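
A minimal sketch of that choice, assuming each registration can be reduced to
a name and an authorized flag. `Entry` and `pick_entry` are hypothetical names
used for illustration; only the `small-business:` prefix comes from the rule.

```python
from dataclasses import dataclass
from typing import List, Optional

# Prefix of the plugin's manifest copy.
PLUGIN_PREFIX = "small-business:"


@dataclass(frozen=True)
class Entry:
    """Hypothetical record for one registration of a connector."""

    name: str
    authorized: bool


def pick_entry(entries: List[Entry]) -> Optional[Entry]:
    """Return the registration to call, or None if none is authorized."""
    live = [e for e in entries if e.authorized]
    # False sorts before True, so the owner's entry precedes the plugin copy.
    live.sort(key=lambda e: e.name.startswith(PLUGIN_PREFIX))
    return live[0] if live else None
```

In this sketch `None` means neither registration is authorized; a refusal from
the plugin copy alone does not produce it while the owner's entry is live.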

| Connector | Tool | Shape that works |
|---|---|---|
| Airwallex | `list_billing_invoices` | For "what is unpaid", pass both `status: FINALIZED` and `payment_status: UNPAID`, because a `VOIDED` invoice still reports `UNPAID`. Rows carry `billing_customer_id`, not a customer name; call `retrieve_billing_customer` for the name and email. The `number` field is Airwallex's own numbering; the ledger invoice number, when present, is in `metadata`. Date filters (`from_created_at`, `to_created_at`) take the `+0000` offset form; a trailing `Z` is rejected on the invoice list (Airwallex's own trap list). Take tool names from the connected server's tool list. |
| Gusto | `update_payroll` | Always call `get_payroll` first. Values **replace**: `hours: "45"` sets 45, it does not add 45, so compute the total from the current value and show "40 → 45" before calling. Omitted employees and lines are left alone (partial update). A payroll with no materialized roster (`employee_compensations` empty, `calculated_at` null) needs one call with an empty `employee_compensations` array to populate it, then the real call. Hourly lines can be edited only for nonexempt FLSA statuses; a salaried person's adjustment goes in `fixed_compensations` under an existing name. This tool cannot submit a payroll; that is `run_payroll`, which this plugin never calls. |
| Gusto | `list_time_records` | Takes the period's start and end dates. Read `source` before any other field: `native` gives `shifts`, `third_party` gives `timesheets`, `none` gives neither. A company with both kinds of tracking returns only the third-party records. Contractor clock times come back null unless an admin entered them. |
| Gusto | `record_time` | Required: `company_uuid`, `company_member_uuid` (from `list_time_records`, not an employee uuid), `shift_started_at` and `shift_ended_at` as ISO 8601 **with an explicit UTC offset** and in the past, and `timezone` as an IANA name. `on_existing` defaults to `add`; pass `update` plus `shift_id` to correct an entry, or the hours land twice. `shift_id` is the shift's id under `shifts` on native tracking, and the timesheet's **top-level** id on third-party tracking (the nested entry id is refused). On native tracking an `update` also requires `job_uuid`, and an `add` for a worker with several jobs is refused with `ambiguous_job` until one is chosen; omit `job_uuid` for a contractor. The native response carries no resulting hours, so confirm by re-reading `list_time_records`. A contractor's re-read shows the hours with blank clock times, which is success, not failure; do not write again. |
| Gusto | `list_payrolls` | A bare call covers pay periods that ended in the six months up to today, so a current period that has not ended yet is missing. To find the run to stage, pass `processing_statuses: unprocessed` with `end_date` up to three months ahead, then take the item whose `check_date` is nearest. `calculated_at: null` marks a payroll whose roster is not yet materialized (see `update_payroll`). |
| HubSpot | `get_crm_objects` | Takes explicit object IDs only. For any list or filter query ("open deals," "contacts created this month") use `search_crm_objects` with filters, then `get_crm_objects` for the full records if needed. |
| HubSpot | `query_crm_data` | One required parameter, `sql`: a HubSpot-dialect query (one object type per query, no JOINs, `hs_object_id` as the id). Free text or any other parameter name fails with a raw "Missing required field" error that does not name the field. Call `tool_guidance` first (its own rule) and confirm property names with `search_properties`; for simple filters `search_crm_objects` is the easier path. |
| Intuit QuickBooks | `qbo_contact_search_customer` | The parameter is `customer_name`, not `query`. |
| Intuit QuickBooks | `qbo_accounting_get_ap_aging_summary` | Nets vendor credits into its buckets and reports negative overdue totals on any set of books; instead, read `qbo_accounting_get_ap_aging_detail` with `transaction_type` unset and bucket the rows yourself (`quickbooks-report-traps.md`, Trap 6). |
| Intuit QuickBooks | `profit_loss_quickbooks_account` | The response's `totalExpenses`, `grossProfit`, and `grossProfitMargin` report 0 / 100% while the rows and `monthlyBreakdown` carry the real figures; read those (Trap 2). |
| Intuit QuickBooks | `qbo_payroll_get_company_payroll_readiness` | Can answer `has_employees: false` while `qbo_payroll_get_employees` returns a `total_count` for the same company. Read both, report both, and stage nothing while readiness says not ready (Trap 7). |
| Mailchimp | `get_capabilities` | Needs both `user_request` (what the owner is trying to do, in words) and a `category` from its enum. Present the reply verbatim, per the connector's own instruction. |
| Salesforce | `discover`, `describe`, `dispatch_readonly`, `dispatch` | Four tools, one flow, every time. Call `discover` with what you are trying to do in plain words; it returns ranked operations. Call `describe` on the one you pick and read its parameters before running it. Use `dispatch_readonly` for any read (a count, a SOQL query, a search), and `dispatch` only for the write the owner approved; it enforces the signed-in user's access. Never `dispatch` a read, and never `dispatch` an operation you did not `describe`. There is no delete. The Headless 360 server is owner-added (custom connector, per-org address). |
| Shopify | `get-inventory-levels` | One `productId` per call; there is no bulk read. Loop the products the run needs, and say how many were read if the catalog is large. |
| Square | `get_service_info` and `get_type_info` | Need a `service` string first (e.g. `payments`, `refunds`, `inventory`, `customers`); a bare call fails. Then `make_api_request` against that service. |
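
**Sketch: Airwallex unpaid invoices.** A minimal sketch of the arguments for
`list_billing_invoices`. The parameter names, the two status values, and the
`+0000` offset come from the Airwallex row; the rest of the timestamp layout
(`T` separator, whole seconds) is an assumption, and both helper names are
hypothetical.

```python
from datetime import datetime, timezone
from typing import Dict


def offset_timestamp(moment: datetime) -> str:
    """Hypothetical helper: format a moment in UTC with a +0000 suffix."""
    if moment.utcoffset() is None:
        raise ValueError("naive datetime: attach a time zone first")
    # %z renders UTC as +0000 rather than Z.
    # Assumption: the date and time layout before the offset.
    return moment.astimezone(timezone.utc).strftime("%Y-%m-%dT%H:%M:%S%z")


def unpaid_invoice_args(start: datetime, end: datetime) -> Dict[str, str]:
    """Hypothetical helper: arguments for a "what is unpaid" query."""
    return {
        # Both filters together, because a VOIDED invoice also reports UNPAID.
        "status": "FINALIZED",
        "payment_status": "UNPAID",
        "from_created_at": offset_timestamp(start),
        "to_created_at": offset_timestamp(end),
    }
```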
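
**Sketch: finding and editing a Gusto payroll.** A minimal sketch of the
`list_payrolls` and `update_payroll` rows: look ahead for the unprocessed run,
check whether its roster is materialized, and turn "add 5 hours" into a
replacement value. The field names come from those rows. The helper names are
hypothetical, and three things are assumptions: dates are `YYYY-MM-DD`
strings, `processing_statuses` takes a plain string, and "nearest" means the
smallest distance from today in either direction.

```python
from datetime import date, timedelta
from decimal import Decimal
from typing import Dict, List, Tuple


def list_payrolls_args(today: date) -> Dict[str, str]:
    """Hypothetical helper: reach past today to include the open period."""
    # 89 days never exceeds three calendar months.
    end = today + timedelta(days=89)
    # Assumption: a plain string value and an ISO date.
    return {"processing_statuses": "unprocessed", "end_date": end.isoformat()}


def run_to_stage(payrolls: List[dict], today: date) -> dict:
    """Hypothetical helper: the payroll whose check_date is nearest today."""
    # Assumption: check_date is YYYY-MM-DD and "nearest" is absolute distance.
    return min(
        payrolls,
        key=lambda p: abs(date.fromisoformat(p["check_date"]) - today),
    )


def needs_roster(payroll: dict) -> bool:
    """True if an empty-array call must populate the roster first."""
    return (
        not payroll.get("employee_compensations")
        and payroll.get("calculated_at") is None
    )


def plan_hours(current: str, extra: str) -> Tuple[str, str]:
    """Return the replacement value and the change to show the owner."""
    # Values replace, so send the total rather than the increment.
    total = Decimal(current) + Decimal(extra)
    return str(total), f"{current} → {total}"
```

With a current value of `"40"` from `get_payroll`, `plan_hours("40", "5")`
returns `("45", "40 → 45")`. `Decimal` keeps fractional hours exact.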
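
**Sketch: Gusto `record_time` arguments.** A minimal sketch that checks the
shape rules in the `record_time` row before any write. The argument names come
from that row; `record_time_args` and its `source`, `contractor`, and `now`
parameters are hypothetical. It assumes the contractor rule (omit `job_uuid`)
takes precedence over the native `update` rule.

```python
from datetime import datetime, timezone
from typing import Dict, Optional


def record_time_args(
    company_uuid: str,
    company_member_uuid: str,  # from list_time_records, not an employee uuid
    start: datetime,
    end: datetime,
    tz_name: str,  # IANA name, e.g. "America/Chicago"
    source: str,  # the source value reported by list_time_records
    shift_id: Optional[str] = None,  # set only when correcting an entry
    job_uuid: Optional[str] = None,
    contractor: bool = False,
    now: Optional[datetime] = None,
) -> Dict[str, str]:
    """Hypothetical helper: build and check arguments for record_time."""
    now = now or datetime.now(timezone.utc)
    for moment in (start, end):
        if moment.utcoffset() is None:
            raise ValueError("shift times need an explicit UTC offset")
        if moment >= now:
            raise ValueError("shift times must be in the past")

    args = {
        "company_uuid": company_uuid,
        "company_member_uuid": company_member_uuid,
        # isoformat() on an aware datetime includes the offset.
        "shift_started_at": start.isoformat(),
        "shift_ended_at": end.isoformat(),
        "timezone": tz_name,
    }
    if shift_id is not None:
        # Assumption: contractors are exempt from the native job_uuid rule.
        if source == "native" and not contractor and job_uuid is None:
            raise ValueError("a native update also needs job_uuid")
        # Without this pair the default "add" would record the hours twice.
        args["on_existing"] = "update"
        args["shift_id"] = shift_id
    if job_uuid is not None and not contractor:
        args["job_uuid"] = job_uuid
    return args
```

Deriving `on_existing` from the presence of `shift_id` keeps the two from
being sent separately.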
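
**Sketch: the Salesforce flow.** A minimal sketch of which tool comes next
once `discover` has returned an operation. The tool names come from the
Salesforce row; `next_tool` and its parameters are hypothetical, and it
assumes the caller tracks which operations it has already described.

```python
from typing import Set


def next_tool(
    operation: str,
    described: Set[str],  # assumption: tracked by the caller
    is_write: bool,
    owner_approved: bool = False,
) -> str:
    """Hypothetical helper: name the tool to call next for an operation."""
    if operation not in described:
        # Nothing runs until its parameters have been read.
        return "describe"
    if not is_write:
        # Counts, SOQL queries, and searches never go through dispatch.
        return "dispatch_readonly"
    if not owner_approved:
        raise PermissionError("the owner has not approved this write")
    return "dispatch"
```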

**Adding a row.** When a call fails on shape and succeeds on retry, add the
row here rather than to one skill: every skill that touches the connector
gets the fix at once. Keep it to shape; behaviour traps go in the connector's
own trap file (`quickbooks-report-traps.md`, `gmail-inbox-traps.md`).
