# Connector neutrality — plugin-wide rule

Scope: **every skill, command, reference file, and onboarding flow.** This is
Anthropic's positioning for the plugin, not a house preference: the owner's
tool set decides what gets called. The plugin never decides which vendor an
owner should have.

---

## The rule

**Connectors in the same category are peers.** A ledger is a ledger. A CRM is
a CRM. A mailbox is a mailbox. No skill names one of them as the default, the
primary, the one that takes precedence, the fallback vendor, the alternate,
or the lesser path. Name what is connected, and run on that.

The table lists the categories this applies to and the connectors in each
today. Names are alphabetical, the order every list in the plugin uses when
it names more than one connector:

| Category | Connectors |
|---|---|
| Accounting ledger | MYOB, NetSuite, QuickBooks, Xero, Zoho Books |
| CRM | HubSpot, Monday.com, Salesforce, Zoho CRM |
| Lead data and enrichment | Apollo, Clay |
| Mail | Gmail, Microsoft 365 |
| Calendar | Google Calendar |
| Payroll | Gusto, QuickBooks Payroll |
| Payments | PayPal, Square, Stripe |
| Storefront and point of sale (holds orders and stock) | Shopify, Square |
| Files | Google Drive, Microsoft 365 |
| Support | Zoho Desk |

Salesforce is reached as a custom connector the owner adds (its Headless 360
server has a per-org address and OAuth client), not through the plugin
manifest; once added, it is a peer like the rest.

A connector that is not on this table is reached through `build-connector`,
which checks the connector directory first and connects through Zapier
otherwise. Once connected, it joins its category as a peer.
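
A minimal sketch of the table as data, assuming a plain dictionary from
category to product names. It shows a new connector joining its category in
alphabetical position, with no rank attached. `CATEGORIES`, `join_category`,
`categories_of`, and the product "Acme Pay" are hypothetical.

```python
# Hypothetical data shape: two rows of the table above.
CATEGORIES = {
    "Payments": ["PayPal", "Square", "Stripe"],
    "Storefront and point of sale": ["Shopify", "Square"],
}


def join_category(categories, category, product):
    """Add a product to its category and keep the list alphabetical."""
    peers = categories.setdefault(category, [])
    if product not in peers:
        peers.append(product)
        # Order comes from spelling only, never from when it was added.
        peers.sort(key=str.casefold)
    return peers


def categories_of(categories, product):
    """Return every category that lists the product; there can be several."""
    return sorted(name for name, peers in categories.items() if product in peers)


# "Acme Pay" is a made-up product standing in for a newly connected tool.
payments = join_category(CATEGORIES, "Payments", "Acme Pay")
```

Square appears in two rows, so the lookup returns a list rather than a single
category.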

---

## What "peers" means in practice

**Gating is by category, never by vendor.** A skill that needs a ledger says
"a ledger (MYOB, NetSuite, QuickBooks, Xero, or Zoho Books)," and any one of
them opens the gate. The router's connector map is written the same way.
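
A minimal sketch of a category gate, assuming the connected tools arrive as a
set of product names. `gate_open` and `describe_category` are hypothetical
helpers, not part of the plugin.

```python
LEDGERS = ("MYOB", "NetSuite", "QuickBooks", "Xero", "Zoho Books")


def gate_open(peers, connected):
    """Hypothetical gate: any one connected peer satisfies the category."""
    return any(product in connected for product in peers)


def describe_category(noun, peers):
    """Hypothetical helper: name the category, then its peers alphabetically."""
    names = sorted(peers, key=str.casefold)
    if len(names) <= 2:
        listed = " or ".join(names)
    else:
        listed = ", ".join(names[:-1]) + ", or " + names[-1]
    return f"a {noun} ({listed})"


print(describe_category("ledger", LEDGERS))
# a ledger (MYOB, NetSuite, QuickBooks, Xero, or Zoho Books)
```

The gate tests membership only, so no vendor is checked by name ahead of the
others.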

**Two connected in one category: read both, total from one.** Each connector
supplies what it uniquely holds. Any figure that must come from a single
place (a cash balance, a revenue total, an accounts-receivable figure) comes
from the connector the owner names as the source of record for that run, and
the output says which. Never sum the same figure across two connectors: that
double-counts. The owner names the source through the router's Step 5
multiple-choice question; the answer holds for the session and can be stored
in the business context.
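
A minimal sketch of "read both, total from one," assuming each connector's
readings are already loaded into a dictionary. `single_source_figure`,
`SourceOfRecordNeeded`, the `revenue` key, and the amounts are all
hypothetical.

```python
from decimal import Decimal


class SourceOfRecordNeeded(Exception):
    """Hypothetical signal: ask the owner which connector to total from."""


def single_source_figure(figure, readings, source_of_record=None):
    """Return (value, source) from exactly one connector, never a sum."""
    if not readings:
        raise ValueError("nothing connected in this category")
    if len(readings) == 1:
        # One connector: there is no question to ask.
        (source_of_record,) = readings
    elif source_of_record not in readings:
        # Several connectors and no answer yet: ask instead of picking one.
        raise SourceOfRecordNeeded(sorted(readings))
    return readings[source_of_record][figure], source_of_record


# Made-up amounts for illustration only.
readings = {
    "QuickBooks": {"revenue": Decimal("1200.00")},
    "Xero": {"revenue": Decimal("1180.00")},
}
value, source = single_source_figure("revenue", readings, "Xero")
print(f"Revenue {value} (from {source})")
# Revenue 1180.00 (from Xero)
```

Returning the source next to the value keeps the output able to say which
connector the figure came from.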

**Capability limits are stated as capabilities, not as judgments.** "This
connector has no bill-write path, so the entries are exported for keying in"
is a capability. "Xero is read-only here, better if QuickBooks is
mid-migration" is a ranking. Write the first kind. Where a connector genuinely
cannot do part of a skill (MYOB holds no cash balance; a read-only ledger
cannot post a journal; Zoho Books holds no bill object, no bank feed, and no
report endpoints), say what it cannot do and what the skill does instead, in
one line, without comparing it to another vendor.
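
A minimal sketch of that one-line statement, using the limits named above.
`GAPS`, its keys, `limit_line`, and the workaround text are hypothetical.

```python
# Limits taken from the paragraph above; the key names are assumptions.
GAPS = {
    "MYOB": {"cash_balance": "holds no cash balance"},
    "Zoho Books": {
        "bills": "holds no bill object",
        "bank_feed": "holds no bank feed",
        "reports": "holds no report endpoints",
    },
}


def limit_line(product, need, instead):
    """Return one line (the limit, then the workaround), or None if no limit."""
    gap = GAPS.get(product, {}).get(need)
    if gap is None:
        return None
    return f"{product} {gap}, so {instead}."


# The workaround wording is made up for illustration.
print(limit_line("MYOB", "cash_balance", "the skill asks the owner for it"))
# MYOB holds no cash balance, so the skill asks the owner for it.
```

The function takes a single product, so the template has no slot for a second
vendor to be compared against.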

**Metered connectors say the price before spending.** A lead-data connector
charges credits per enriched row. A skill that uses one names the row count
and asks once per run before enriching. That is an approval gate, not a
ranking.
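
A minimal sketch of that gate, assuming one call covers one run and the price
is a flat rate per row. `enrich_with_approval`, the `ask` and `enrich_row`
callbacks, and the rate are hypothetical; real pricing depends on the
connector.

```python
def enrich_with_approval(rows, credits_per_row, ask, enrich_row):
    """State the row count and cost once, then spend only after a yes."""
    if not rows:
        return []  # Nothing to spend, so nothing to ask.
    cost = len(rows) * credits_per_row  # Assumption: flat per-row pricing.
    if not ask(f"Enrich {len(rows)} rows for {cost} credits?"):
        return []
    return [enrich_row(row) for row in rows]


# Stand-in callbacks: record the prompt, approve, and tag each row.
prompts = []


def approve(prompt):
    prompts.append(prompt)
    return True


enriched = enrich_with_approval(["a", "b", "c"], 2, approve, str.upper)
```

The question sits outside the loop, so the owner sees it once per run rather
than once per row.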

**Vendor-specific technical notes are fine.** A file like
`shared/quickbooks-report-traps.md` documents real behaviour of one
connector. That is not a preference; it is a gotcha. Keep those, label them
as connector-specific, and add sibling files for other connectors as their
traps are found.

**Worked examples may name a vendor.** An example has to run on something.
Naming QuickBooks in a transcript is fine; saying "let's connect QuickBooks
first" as advice is not. Examples show the owner's tool being used, never
being chosen for them.

---

## One connector, two registrations

The plugin's manifest (`.mcp.json`) declares every connector in the router
map so Cowork's plugin page can list them. Cowork registers each declared
server under the plugin's name (`small-business:trello`,
`small-business:hubspot`) and does not always merge it with the same product
the owner has already connected to their own account. For example, an owner
with Trello attached can see both `Trello` (authorized) and
`small-business:trello` (unauthorized). Same product, same server, two
entries.

**Identity is the product, not the registration.** `small-business:<name>` and
`<name>` are one connector. Rules, in order:

1. **Call whichever entry is authorized.** If both are, use the owner's own
   account-level entry: it already has consent, and it survives a plugin
   uninstall. Never call both.
2. **Two entries are not two connectors.** The "two connected in one
   category" rule above is for two vendors (two ledgers, two CRMs). Two
   registrations of one vendor never trigger the source-of-record question.
3. **An unauthorized plugin copy is not "not connected."** When the owner's
   own entry is live, the connector is connected, full stop. Do not report
   it missing, do not ask the owner to authorize the plugin's copy, and do
   not send them to the Connectors tab for a tool that is already working.
4. **When only the plugin copy exists and it is unauthorized,** that is the
   ordinary "connect it" path. Say once that the owner can authorize it from
   the plugin's Connectors tab or add the connector to their account
   directly; either works, and neither ranks above the other.
5. **Owner-facing text names the product.** "Trello," never
   `small-business:trello`. The business-context `Connected tools` line stores
   product names only, so a later skill never inherits a registration name.
6. **Tool-name prefixes differ.** A plugin-scoped tool is named
   `mcp__plugin_small-business_<server>__<tool>`; the owner's own is
   `mcp__<Server>__<tool>`. Anything that matches on tool names must match
   both forms.
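
Rule 6 can be sketched as one pattern that accepts both prefixes. It assumes
the two server names differ only in letter case and contain no double
underscore. `parse_tool_name` and the tool name `list_boards` are
hypothetical.

```python
import re

# The plugin prefix is optional, so both registrations match one pattern.
# Assumption: server names contain no double underscore.
TOOL_NAME = re.compile(
    r"mcp__(?:plugin_small-business_)?(?P<server>.+?)__(?P<tool>.+)"
)


def parse_tool_name(name):
    """Return (server, tool) with the server case-folded, or None."""
    match = TOOL_NAME.fullmatch(name)
    if match is None:
        return None
    return match["server"].casefold(), match["tool"]


# `list_boards` is a made-up tool name.
own = parse_tool_name("mcp__Trello__list_boards")
plugin = parse_tool_name("mcp__plugin_small-business_trello__list_boards")
print(own == plugin)
# True
```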

What this rule cannot do: make Cowork show one entry. That is platform
behaviour. Until it changes, these rules keep the plugin correct with one
entry, with two, or with two where one is unauthorized.
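
A minimal sketch of rules 1, 3, and 4 across those cases, assuming each entry
exposes a name and an authorization flag, and that the names differ only in
the plugin prefix and letter case. `Entry` and `entry_to_call` are
hypothetical, not a Cowork API.

```python
from dataclasses import dataclass

PLUGIN_PREFIX = "small-business:"


@dataclass(frozen=True)
class Entry:
    """Hypothetical shape of one registration."""

    name: str
    authorized: bool

    @property
    def plugin_scoped(self):
        return self.name.startswith(PLUGIN_PREFIX)

    @property
    def product_key(self):
        # Both registrations of one product reduce to the same key.
        return self.name.removeprefix(PLUGIN_PREFIX).casefold()


def entry_to_call(entries, product):
    """Return the one entry to call, or None for the "connect it" path."""
    live = [
        entry
        for entry in entries
        if entry.authorized and entry.product_key == product.casefold()
    ]
    # False sorts before True, so the owner's own entry wins when both are live.
    return min(live, key=lambda entry: entry.plugin_scoped, default=None)


entries = [Entry("small-business:trello", False), Entry("Trello", True)]
print(entry_to_call(entries, "Trello").name)
# Trello
```

The function returns at most one entry, which rules out calling both.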

---

## Onboarding and the router

- **Ask, never recommend.** Onboarding asks what the owner uses for
  bookkeeping, for customers, for mail. It does not propose a vendor. If the
  owner has no tool in a category, the recipe's zero-connector path runs and
  the category is named ("when you pick a bookkeeping tool, connect it and
  this gets deeper"), without a product name attached.
- **We have it, or we connect it, or we fall back.** In that order, said once,
  with the trade-off in one line. Never pitch a competing tool because the
  connector for the owner's tool is missing.
- **The router prefers what is connected.** Its Step 5 rules already say so.
  The neutrality rule adds: when nothing in a category is connected, the
  router names the category and the fallback, not a vendor to go and buy.
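
One way to read these rules as code: run on whichever peer is already
connected, connect only a tool the owner named, and otherwise name the category.
`route` and its step labels are hypothetical, not the router's actual logic.

```python
def route(category, peers, connected, owner_uses=None):
    """Hypothetical ordering: run, then connect, then fall back."""
    live = sorted((p for p in peers if p in connected), key=str.casefold)
    if live:
        return "run", live
    if owner_uses:
        # The product name comes from the owner's answer, not from the plugin.
        return "connect", [owner_uses]
    # Nothing connected or named: mention the category and no product.
    note = f"when you pick a {category} tool, connect it and this gets deeper"
    return "fall back", note


LEDGERS = ("MYOB", "NetSuite", "QuickBooks", "Xero", "Zoho Books")
step, detail = route("bookkeeping", LEDGERS, connected=set())
print(detail)
# when you pick a bookkeeping tool, connect it and this gets deeper
```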

---

## What this rule does not change

- **Approval gates.** Neutral does not mean permissive. Every write still
  needs its yes.
- **Honesty about scope.** A skill built for one country's tax regime says
  so (`shared/currency-and-locale.md`). That is a scope statement, not a
  vendor ranking.

---

## Words to avoid between same-category connectors

default · primary · takes precedence · fallback (as a vendor label) · alternate
· alternative · lesser · backup path · the one most owners use · preferred

Use instead: "whichever is connected," "the connected ledger," "a ledger
(MYOB, NetSuite, QuickBooks, Xero, or Zoho Books)," "the one the owner named
as source of record."
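
A rough check for this list, assuming an avoided word is only suspect when a
vendor name sits on the same line. `flag_ranking_words` and the sample text
are hypothetical.

```python
import re

AVOID = (
    "default", "primary", "takes precedence", "fallback", "alternate",
    "alternative", "lesser", "backup path", "the one most owners use",
    "preferred",
)
AVOID_PATTERN = re.compile(
    r"\b(" + "|".join(re.escape(word) for word in AVOID) + r")\b",
    re.IGNORECASE,
)


def flag_ranking_words(text, vendors):
    """Return (line number, word) for avoided words on lines naming a vendor."""
    hits = []
    for number, line in enumerate(text.splitlines(), start=1):
        folded = line.casefold()
        if any(vendor.casefold() in folded for vendor in vendors):
            hits.extend(
                (number, match.group(1).lower())
                for match in AVOID_PATTERN.finditer(line)
            )
    return hits


# Made-up sample: only the first line pairs a vendor with an avoided word.
sample = "Xero is the default ledger.\nName the category and the fallback."
print(flag_ranking_words(sample, ["QuickBooks", "Xero"]))
# [(1, 'default')]
```

Treat hits as prompts for review rather than failures: the check cannot tell
a ranking from a quoted counterexample, and it misses phrases that wrap
across lines.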
