# One CRM of record

The same rule the ledger follows, applied to the CRM: **a business has one
CRM, and skills read that one, not two blended together.** HubSpot, Monday.com,
Salesforce, and Zoho CRM are peers (`connector-neutrality.md`); whichever is
connected is the CRM of record. If two are connected, the owner names one (the
router's Step 5 multiple-choice), and the skill states which one it is using
and reads only that one for the lead pool and pipeline totals. Merging two CRMs
produces duplicate contacts, double-counted pipeline, and a call list with the
same person on it twice.
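
A minimal sketch of that selection rule. The helper `pick_crm_of_record`, its
arguments, and the `None` return for "nothing connected" are hypothetical; only
the one-CRM rule comes from this page.

```python
def pick_crm_of_record(connected, owner_choice=None):
    """Hypothetical helper: return exactly one CRM name, never a merge."""
    if not connected:
        return None  # Assumption: the caller handles "no CRM connected".
    if len(connected) == 1:
        return connected[0]  # The only connected CRM is the CRM of record.
    if owner_choice in connected:
        return owner_choice  # Two or more connected: the owner's pick wins.
    # No valid pick yet, so refuse to guess and ask the owner instead.
    raise ValueError("Ask the owner to name one of: " + ", ".join(connected))


print(pick_crm_of_record(["HubSpot", "Zoho CRM"], owner_choice="Zoho CRM"))
```

Raising instead of defaulting to the first entry keeps connection order from
quietly deciding whose pipeline gets reported.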

**Verify the org before any record contributes to an answer.** Zoho's
`getOrganization` returns the company name; if it doesn't match the business
you're working for, stop and say so rather than reporting another company's
pipeline.
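
One way that check could look, assuming the company name has already been read
out of the `getOrganization` response. `verify_org`, `WrongOrgError`, the sample
company, and the choice to ignore case and spacing are all assumptions.

```python
class WrongOrgError(Exception):
    """Hypothetical error: the connected org is not the business we serve."""


def verify_org(org_company_name, expected_business):
    """Hypothetical helper: raise before any record is used if names differ."""

    def normalize(name):
        # Assumption: only case and whitespace differences are tolerated.
        return " ".join(name.casefold().split())

    if normalize(org_company_name) != normalize(expected_business):
        raise WrongOrgError(
            f"Connected org is {org_company_name!r}, expected {expected_business!r}"
        )


verify_org("Acme  Plumbing", "acme plumbing")  # Made-up name; does not raise.
```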

**An auth banner is not an outage.** Probe with one cheap read before
declaring a CRM unavailable and falling back to CSV.
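
A sketch of probe-then-fall-back. `choose_source`, `ConnectorError`, and the
`cheap_read` callable (say, fetching a single record) are hypothetical
stand-ins for whatever the connector actually exposes.

```python
class ConnectorError(Exception):
    """Hypothetical error raised when a connector call fails."""


def choose_source(cheap_read):
    """Hypothetical helper: decide CRM vs. CSV from a real read, not a banner."""
    try:
        cheap_read()  # One small read; its result is not needed.
    except ConnectorError as exc:
        # The read itself failed, so fall back and keep the reason to report.
        return "csv", f"CRM probe failed: {exc}"
    return "crm", None


print(choose_source(lambda: {"id": "1"}))  # ('crm', None)
```

The banner is deliberately not an input: only the outcome of the read decides.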

---

## Field mapping — HubSpot, Salesforce, Zoho CRM

These three CRMs model leads differently, and the difference matters more than
the field names. Monday.com has no lead object; its board-as-CRM shape is in
the crm-autopilot skill body. The Salesforce names are the standard object and
field API names; they are reached through Headless 360's four tools
(`discover`, `describe`, `dispatch_readonly`, `dispatch`), never as tools of
their own (see `connector-call-shapes.md`).

| What the skill needs | HubSpot | Salesforce | Zoho CRM |
|---|---|---|---|
| The lead pool | Contacts filtered `lifecyclestage` = `Lead`/`MQL` | **The `Lead` object** with `IsConverted = false` — a converted lead's row persists and must be excluded | **The `Leads` module** — a separate module, not a stage on a contact |
| Lead status | `hs_lead_status` (exclude `Unqualified`) | `Status` (exclude the org's unqualified values; to get the picklist, find an object-describe operation with `discover`, `describe` it, then run it with `dispatch_readonly`; `describe` itself describes operations, not objects) | `Lead_Status` (exclude `Not Qualified` / `Junk Lead`) |
| Company | An **associated company record** — a second hop | `Company`, a plain field on the lead; on a contact, `AccountId` → `Account.Name` | **`Company`, a plain field on the lead itself** — no hop |
| Where it came from | `hs_analytics_source` | `LeadSource` | `Lead_Source` |
| Last touch | `notes_last_contacted` | `LastActivityDate` — set by completed Tasks and Events, null on a record nothing was ever logged against | `Last_Activity_Time` — **populated on Deals, frequently null on Leads** (see below) |
| Created | `createdate` | `CreatedDate` | `Created_Time` |
| Deals | Deals: `dealname`, `dealstage`, `amount`, `closedate` | `Opportunity`: `Name`, `StageName`, `Amount`, `CloseDate`, `NextStep`, `IsClosed` | Deals: `Deal_Name`, `Stage`, `Amount`, `Closing_Date` |
| Deal's company | associated company | `AccountId` → `Account.Name` | `Account_Name` (a lookup — read `.name`) |
| Activity logging | note on the contact timeline | a `Task` (call, email) or `Event` (meeting) with `WhoId` = the contact and `WhatId` = the opportunity | a record in `Calls` / `Tasks`, or a Note |
| Free-text search | `search_crm_objects` | `discover` "search records", `describe` it, then `dispatch_readonly`; for anything selective, SOQL through the query operation, using the same three steps | `searchRecords`, or `executeCOQLQuery` for anything selective |
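
The single-field lead rows of the table can be sketched as one lookup, so
scoring code never branches on field names. The field names and excluded
statuses come from the table; the neutral keys, both helpers, and the
assumption that each record arrives as a flat dict are hypothetical.

```python
# CRM field names from the mapping table, keyed by hypothetical neutral names.
LEAD_FIELDS = {
    "hubspot": {
        "status": "hs_lead_status",
        "source": "hs_analytics_source",
        "last_touch": "notes_last_contacted",
        "created": "createdate",
    },
    "salesforce": {
        "status": "Status",
        "source": "LeadSource",
        "last_touch": "LastActivityDate",
        "created": "CreatedDate",
    },
    "zoho": {
        "status": "Lead_Status",
        "source": "Lead_Source",
        "last_touch": "Last_Activity_Time",
        "created": "Created_Time",
    },
}

# Salesforce is absent on purpose: its unqualified values are org-specific.
EXCLUDED_STATUSES = {
    "hubspot": {"Unqualified"},
    "zoho": {"Not Qualified", "Junk Lead"},
}


def normalize_lead(crm, record):
    """Hypothetical helper. Assumes a flat dict; missing fields become None."""
    return {key: record.get(field) for key, field in LEAD_FIELDS[crm].items()}


def is_workable(crm, lead, org_unqualified=()):
    """Hypothetical helper: False when the lead's status is an excluded one."""
    excluded = EXCLUDED_STATUSES.get(crm, set()) | set(org_unqualified)
    return lead["status"] not in excluded


lead = normalize_lead("zoho", {"Lead_Status": "Junk Lead"})
print(is_workable("zoho", lead))  # False
```

For Salesforce, pass the values read from the org's picklist as
`org_unqualified`.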

### The one structural difference worth knowing

**In Zoho, a lead carries its own company name** (as does a Salesforce lead).
HubSpot needs the contact's associated company record to score company fit,
and when that association is missing, the fit dimension silently scores flat.
Zoho's plain `Company` field means company fit is readable straight off the
lead. Where Zoho is the CRM of record, company fit is *more* reliable, not
less.
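
A sketch of the hop versus no-hop difference. `lead_company` and the
`fetch_associated_company` callable (assumed to return a dict with a `name`
key, or `None`) are hypothetical, not connector calls.

```python
def lead_company(crm, lead, fetch_associated_company=None):
    """Hypothetical helper: return the company name, or None if unknown."""
    if crm in ("zoho", "salesforce"):
        return lead.get("Company")  # Plain field on the lead; no second hop.
    if crm == "hubspot":
        if fetch_associated_company is None:
            return None  # No way to make the second hop.
        # Second hop; assumed to return None when the association is missing.
        company = fetch_associated_company(lead)
        return company.get("name") if company else None
    raise ValueError(f"No lead object mapped for {crm!r}")


print(lead_company("zoho", {"Company": "Acme"}))       # Acme
print(lead_company("hubspot", {}, lambda lead: None))  # None
```

Returning `None` rather than an empty string lets the scorer report fit as
unknown instead of scoring it flat without saying so.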

### Two things that can be null or identical

Either one makes a dimension score flat if you trust the field unchecked:

- **`Last_Activity_Time` can be null on every open lead** while being populated
  on every deal. Where that holds, the recency and engagement dimensions have
  nothing to rank on and the scores collapse: the same flat-score failure as
  HubSpot's, reached from a different direction. Say the signals are empty
  rather than presenting the order as a ranking, and lean on the mailbox
  cross-check.
- **Every open lead can carry the same `Created_Time` to the second** — a bulk
  import stamp, not twelve leads that arrived at once. Lead age computed off it
  is meaningless. This is the same trap as HubSpot's `createdate` and Shopify's
  `createdAt`: **the date a record was imported is not the date the
  relationship started.** Check whether the timestamps are suspiciously
  identical before scoring anything on age.
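
Both traps can be caught with one pre-scoring check. This is a minimal sketch:
`signal_state`, its three labels, and the sample timestamps are hypothetical,
and it only flags the extreme cases (all null, or all identical).

```python
def signal_state(leads, field):
    """Hypothetical helper: classify a field before ranking leads on it."""
    present = [lead[field] for lead in leads if lead.get(field) is not None]
    if not present:
        return "empty"  # Nothing to rank on; say so.
    if len(present) > 1 and len(set(present)) == 1:
        return "identical"  # Several records, one value: likely an import stamp.
    return "usable"


# Made-up bulk import: twelve leads, one timestamp, no logged activity.
leads = [
    {"Created_Time": "2024-01-15T09:30:00+00:00", "Last_Activity_Time": None}
    for _ in range(12)
]
print(signal_state(leads, "Last_Activity_Time"))  # empty
print(signal_state(leads, "Created_Time"))        # identical
```

Only a `usable` field should feed recency, engagement, or age scoring. A mostly
imported pool with a few hand-entered leads passes this check, so it still
deserves a look at how the timestamps cluster.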

### COQL needs a WHERE clause

`select Deal_Name, Amount from Deals limit 12` fails with
`SYNTAX_ERROR: missing clause`. Every COQL query needs a `where`, so give it a
permissive one (`where Amount > 0`, `where Lead_Status != 'Not Qualified'`)
rather than assuming the rest of the query is malformed.
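
One way to make the clause impossible to forget is to build the query string
with `where` as a required argument. `build_coql` is a hypothetical helper; it
only assembles the text and does no escaping.

```python
def build_coql(fields, module, where, limit):
    """Hypothetical helper: assemble a COQL select that always has a where."""
    if not where.strip():
        # Fail locally instead of getting SYNTAX_ERROR back from Zoho.
        raise ValueError("COQL requires a where clause")
    return f"select {', '.join(fields)} from {module} where {where} limit {limit}"


print(build_coql(["Deal_Name", "Amount"], "Deals", "Amount > 0", 12))
# select Deal_Name, Amount from Deals where Amount > 0 limit 12
```

A permissive filter is still a filter: `Amount > 0` leaves out zero-amount
deals, which matters when the answer is a deal count.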

### Converted leads

Zoho converts a lead into Contact + Account + Deal, and the original lead
leaves the open pool. Keep `converted=false` (the default) when pulling a
working lead list; otherwise a closed-won customer reappears as someone to call.
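
A sketch of stating the exclusion explicitly, for Zoho and for Salesforce's
`IsConverted` equivalent. `open_lead_request` is hypothetical;
`converted=false` and `IsConverted = false` come from
this page.

```python
def open_lead_request(crm):
    """Hypothetical helper: the filter or query that leaves converted leads out."""
    if crm == "zoho":
        # Already the default; spelled out so the intent is visible.
        return "converted=false"
    if crm == "salesforce":
        # The converted lead's row persists, so the query must exclude it.
        return "SELECT Id, Company, Status FROM Lead WHERE IsConverted = false"
    raise ValueError(f"No converted-lead filter mapped for {crm!r}")


print(open_lead_request("zoho"))  # converted=false
```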

### What Zoho does not replace

Zoho CRM holds contacts, leads, deals, and activity. It is **not** a substitute
for a mail connector, a calendar, or a revenue source. A skill needing email
context or open time slots still needs Gmail and Calendar regardless of which
CRM is behind it.
