# Currency, country, and financial year — plugin-wide rule

Scope: **every skill that emits an amount, a date in prose, or a period
("this quarter," "year to date").** The plugin is global. Nothing it emits
assumes US dollars, a calendar-year business, or US tax law unless the
business context says the business is in the US.

---

## Where the values come from

Three fields in the `## Business context` block, captured by `smb-onboard`
(format in `skills/smb-onboard/reference/onboard-checklist.md`):

```
- **Country:** <ISO 3166 two-letter code, e.g. GB, AU, NZ, US, CA>
- **Currency:** <ISO 4217 code the business invoices in, e.g. GBP, AUD, USD>
- **Financial year end:** <day and month, e.g. 30 June, 31 March, 31 December>
```
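
A minimal sketch of reading those three fields back out of the block. The
helper name `read_locale_fields` is hypothetical, and treating a value still
wrapped in `<...>` as unfilled is an assumption.

```python
import re

# Labels exactly as they appear in the Business context block.
FIELDS = ("Country", "Currency", "Financial year end")


def read_locale_fields(context_md: str) -> dict:
    """Hypothetical helper: return only the fields that are filled in."""
    found = {}
    for label in FIELDS:
        # Match a line of the form "- **Label:** value".
        pattern = rf"^- \*\*{re.escape(label)}:\*\*[ \t]*(\S.*)$"
        match = re.search(pattern, context_md, re.MULTILINE)
        # Assumption: a value starting with "<" is an unfilled placeholder.
        if match and not match.group(1).startswith("<"):
            found[label] = match.group(1).strip()
    return found


sample = """## Business context
- **Country:** AU
- **Currency:** AUD
- **Financial year end:** 30 June
"""
print(read_locale_fields(sample))
# {'Country': 'AU', 'Currency': 'AUD', 'Financial year end': '30 June'}
```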

**Read them from the ledger before asking.** When a ledger connector is
live, the organisation record carries all three: QuickBooks `company_info`,
Xero `get_organisation_info` and `get_organisation_financial_year`, MYOB
`myob_get_financial_year_dates`, NetSuite `ns_getSubsidiaries` (the
subsidiary record carries country and base currency; the financial year end
comes from the accounting-period setup, so ask if the connector does not
expose it), Zoho Books `get_organization` (`country_code`, `currency_code`,
and `fiscal_year_start_month` as a zero-based month index — `0` is January,
so the year end is the last day of the month before that index). Field names
differ per connector; pull what the connector exposes and ask only for what
it does not.
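
The Zoho Books index is easy to get wrong by one month. A sketch of the
conversion, assuming the year starts on the first day of the indexed month
(the function name is hypothetical):

```python
import calendar


def year_end_from_start_index(start_index: int) -> str:
    """Hypothetical helper: zero-based start month -> 'day month' year end."""
    if not 0 <= start_index <= 11:
        raise ValueError("month index must be between 0 and 11")
    # Index i is calendar month i + 1, so the month before it is month i.
    # Index 0 (January) wraps back to December.
    end_month = start_index or 12
    # Assumption: a non-leap reference year, so February ends on the 28th.
    last_day = calendar.monthrange(2023, end_month)[1]
    return f"{last_day} {calendar.month_name[end_month]}"


print(year_end_from_start_index(0))  # 31 December
print(year_end_from_start_index(3))  # 31 March
print(year_end_from_start_index(6))  # 30 June
```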

**If they are absent when a skill runs,** ask once, in one question: *"Which
country is the business in, and what currency do you invoice in?"* Store the
answer in the block so it is never asked again. Do not block the deliverable
on it: run with the answer for this session if the owner is mid-task and
would rather store it later.

**Never guess a country from a vendor.** A Xero org is not automatically
Australian; a QuickBooks company is not automatically American. Read the
record or ask.
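
The lookup order can be sketched as a merge that reports what is left to ask.
The key names and `resolve_locale` are hypothetical, and letting a stored
value win over the ledger is an assumption.

```python
# Hypothetical normalised keys; real field names differ per connector.
FIELDS = ("country", "currency", "fy_end")


def resolve_locale(stored: dict, ledger: dict) -> tuple:
    """Hypothetical helper: return (known values, fields still to ask for)."""
    values = {}
    for field in FIELDS:
        # Assumption: the stored context takes precedence over the ledger.
        value = stored.get(field) or ledger.get(field)
        if value:
            values[field] = value
    missing = [field for field in FIELDS if field not in values]
    return values, missing


# The vendor name is present but never read, so country stays unknown.
values, missing = resolve_locale({}, {"vendor": "Xero", "currency": "GBP"})
print(values)   # {'currency': 'GBP'}
print(missing)  # ['country', 'fy_end']
```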

---

## Amounts

- **ISO code prefix, always.** `GBP 1,240`, `AUD 18,400`, `USD 0.50`. Never a
  bare `$`, `£`, or `€` in anything a skill emits: a bare symbol is ambiguous
  across four dollar currencies and renders wrong in a mono column.
- **The currency is the stored one.** Every amount a skill emits is in the
  business's `Currency`, with one exception: an amount a processor settles in
  another currency (a Stripe payout in EUR to a GBP business) is shown in that
  settlement currency, with its code named, and never silently converted.
- **Spreadsheet number formats use the code, not a symbol.** `"GBP "#,##0.00`
  in place of `$#,##0.00`. Negative values are still shown in red.
- **Abbreviations keep the code.** `GBP 43k`, `AUD 1.2m`.
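
A minimal sketch of these rules as formatters. The function names, the
two-decimal default, the abbreviation cut-offs, and the position of the minus
sign are assumptions for illustration.

```python
from decimal import Decimal


def format_amount(value: Decimal, code: str, places: int = 2) -> str:
    """Hypothetical helper: ISO code prefix with thousands separators."""
    # Assumption: two decimals by default; some currencies (JPY) use none.
    return f"{code} {value:,.{places}f}"


def abbreviate(value: Decimal, code: str) -> str:
    """Hypothetical helper: short form that keeps the code."""
    # Switch to millions at 999,500 so rounding never produces "1000k".
    if abs(value) >= 999_500:
        return f"{code} {value / 1_000_000:.1f}m"
    if abs(value) >= 1_000:
        return f"{code} {value / 1_000:.0f}k"
    return format_amount(value, code)


def sheet_format(code: str) -> str:
    """Hypothetical helper: positive section, then a red negative section."""
    return f'"{code} "#,##0.00;[Red]"{code} "-#,##0.00'


print(format_amount(Decimal("1240"), "GBP", places=0))  # GBP 1,240
print(format_amount(Decimal("950"), "EUR"))             # EUR 950.00
print(abbreviate(Decimal("1200000"), "AUD"))            # AUD 1.2m
```

The code is a required argument and no exchange rate appears anywhere, so a
EUR payout can only be printed as EUR.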

---

## Thresholds

Skills carry rounding, attention, and legal thresholds ("flag a difference
over 0.50," "expenses over 25 with no receipt," "vendors paid 600 or more").

- **Write thresholds as numbers in the stored currency,** not as USD figures.
  `0.50`, `25`, and `200` are the plugin's rounding and attention cut-offs in
  whatever the business invoices in. They are judgment lines, not legal ones,
  and they do not need converting.
- **A legal threshold names its law.** The USD 600 line for Form 1099-NEC is
  US federal law. A skill that uses it says so, and applies it only when
  `Country` is US.
  There is no generic "contractor threshold"; the number belongs to a regime.
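
One way to keep the two kinds apart is to make the regime part of the
threshold itself. The `Threshold` type and its fields are hypothetical; the
numbers are the ones quoted in this section.

```python
from dataclasses import dataclass
from decimal import Decimal
from typing import Optional


@dataclass(frozen=True)
class Threshold:
    """Hypothetical type: the optional fields are set only for legal lines."""
    amount: Decimal
    law: Optional[str] = None
    country: Optional[str] = None
    currency: Optional[str] = None

    def applies_to(self, country: str) -> bool:
        # Judgment lines apply everywhere; legal ones only in their country.
        return self.country is None or self.country == country

    def label(self, stored_currency: str) -> str:
        # A judgment line takes the stored currency with no conversion.
        text = f"{self.currency or stored_currency} {self.amount}"
        return f"{text} ({self.law})" if self.law else text


NO_RECEIPT = Threshold(Decimal("25"))
NEC_1099 = Threshold(Decimal("600"), "US federal law, 1099-NEC", "US", "USD")

print(NO_RECEIPT.label("GBP"))    # GBP 25
print(NEC_1099.applies_to("GB"))  # False
print(NEC_1099.label("USD"))      # USD 600 (US federal law, 1099-NEC)
```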

---

## Country-scoped flows

Some skills are built for one country's rules today. They do not pretend
otherwise:

- **Check `Country` before running the country-specific path.** If it is not
  the country the path was built for, say so in one line, say what the skill
  can still do, and stop the country-specific math. Example: *"The quarterly
  estimate and 1099 paths are built for US federal tax. Your books are in the
  UK, so I'll hand your accountant the closed-books packet instead of a US
  estimate."*
- **Never run a US calculation on a non-US business and label it an
  estimate.** A wrong tax number with a confident label is the failure this
  rule exists to prevent.
- **Flows scoped this way today:** `tax-season-organizer` and `/tax-prep`
  (US federal estimates and 1099s), `grant-rfp-writer`'s opportunity
  sources (US federal and state portals), `hiring-screener`'s onboarding
  paperwork list (US forms), `job-post-builder`'s offer letter (US
  employment terms, already carrying a jurisdiction disclaimer).
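
The check can be sketched as a gate in front of the country-specific path.
`run_scoped` and its parameters are hypothetical, and raising an error when
`Country` is unknown is an assumption standing in for asking the owner.

```python
from typing import Callable, Optional


def run_scoped(
    country: Optional[str],
    built_for: str,
    path: Callable[[], str],
    fallback_line: str,
) -> str:
    """Hypothetical gate: call `path` only for the country it was built for."""
    if not country:
        # Assumption: an unknown country is resolved first, never defaulted.
        raise ValueError("Country is not set: read the ledger or ask")
    if country != built_for:
        # The country-specific math is never called on this branch.
        return fallback_line
    return path()


def us_estimate() -> str:
    """Hypothetical stand-in for the US federal estimate path."""
    return "US estimate"


note = "Built for US federal tax; sending the closed-books packet instead."
print(run_scoped("GB", "US", us_estimate, note))  # prints the note
print(run_scoped("US", "US", us_estimate, note))  # US estimate
```

Passing the path as a callable means a mismatch never computes a US number,
so there is nothing to mislabel as an estimate.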

---

## Periods and dates

- **"This quarter," "year to date," "FYTD," "last financial year" resolve
  against `Financial year end`,** not the calendar year, unless the owner
  asks for calendar periods. Resolve the financial-year dates once per run and reuse
  them. A 30 June year-end business asking for "Q1" means July to September.
- **Dates in prose follow the owner's country convention** ("14 March" for
  most of the world, "March 14" for the US). Dates in filenames stay ISO
  `YYYY-MM-DD` everywhere.
- **Deadlines belong to a regime.** "Due 15 September" is a US federal
  estimated-tax date. It appears only on the US path.
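
A sketch of the period and date rules, assuming the financial year ends on
the last day of a month and that only `US` uses the month-first form. The
function names and the sample date are hypothetical.

```python
import calendar
from datetime import date


def fy_start(today: date, end_month: int) -> date:
    """Hypothetical helper: first day of the financial year holding `today`."""
    # Assumption: the year ends on the last day of `end_month` (1 to 12).
    start_month = end_month % 12 + 1
    year = today.year if today.month >= start_month else today.year - 1
    return date(year, start_month, 1)


def quarter(start: date, number: int) -> tuple:
    """Hypothetical helper: first and last day of quarter 1 to 4."""
    # Months counted from January of start.year, zero-based.
    first = start.month - 1 + 3 * (number - 1)
    last = first + 2
    end_year, end_month = start.year + last // 12, last % 12 + 1
    return (
        date(start.year + first // 12, first % 12 + 1, 1),
        date(end_year, end_month, calendar.monthrange(end_year, end_month)[1]),
    )


def prose_date(day: date, country: str) -> str:
    """Hypothetical helper. Assumption: month first for US only."""
    month = calendar.month_name[day.month]
    return f"{month} {day.day}" if country == "US" else f"{day.day} {month}"


today = date(2025, 3, 14)
start = fy_start(today, end_month=6)  # resolved once, then reused
q1_start, q1_end = quarter(start, 1)
print(q1_start, q1_end)         # 2024-07-01 2024-09-30
print(prose_date(today, "AU"))  # 14 March
print(today.isoformat())        # 2025-03-14 (the filename form)
```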

---

## Worked examples in reference files

The plugin's reference files carry hundreds of illustrative figures in the
form `USD 1,240`. They are examples of shape and tone, not output, and may
stay in USD. The rules above govern what a skill emits for a real business,
not what a reference file shows as an illustration. New examples may use any
currency; a mix across the plugin is fine and mildly preferable.
