# Document format preference — plugin-wide default and override

**Scope:** skills that hand the owner a document meant to leave the
conversation, such as a proposal, a job post, or a hiring packet. Dashboards,
call sheets, and anything read once and acted on inside chat are out of scope:
the delivery rule in `shared/artifact-style.md` already covers those, and this
file does not change them.

---

## The preference

The preference is set once during `smb-onboard` and stored in the Cowork
session memory directory as the `Output preference` line of the
`## Business context` block (the block format is in
`skills/smb-onboard/reference/onboard-checklist.md`). The six stored values
are `visual artifacts`, `docx`, `md`, `notion`, `canva`, and `best for skill`.

The owner picks from six multiple-choice options, which map onto those values
in that order:

- **A styled page here (HTML artifact)** — the default, and what most owners
  want most of the time. Easy to view, easy to share a link to, nothing to
  download.
- **Word documents (.docx)** — for owners who print, email as attachments, or
  need to hand-edit in Word before sending.
- **Plain markdown or text files** — for owners pasting content into their
  own tools (a job board, an ATS, a CMS) rather than sending a file as-is.
- **Notion pages** — the document is created as a page via the Notion
  connector, in a destination the owner names, never overwriting an existing
  page. If Notion is not connected this run, say so and fall back to the HTML
  artifact; do not block the deliverable. The write rules are the same ones
  `shared/artifact-style.md` sets for the `notion` preference.
- **Canva Docs** — the document is created as a Canva Doc via the Canva
  connector, a new design each run, named with the date, content placed
  verbatim. If Canva is not connected this run, say so and fall back to the
  HTML artifact; do not block the deliverable. The write rules and the
  content limits (no tables, charts, or links in a Canva Doc) are the ones
  `shared/artifact-style.md` sets for the `canva` preference.
- **Whichever fits the moment** — the owner is fine leaving it to judgment
  for each document. Treat this the same as no preference at all.
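
Reading the stored value back might look like the minimal sketch below. The
line shape `- **Output preference:** <value>` comes from the block format in
the onboarding checklist, and `read_output_preference` is a hypothetical
helper name.

```python
import re

# The six stored values, in the same order as the options above.
STORED_VALUES = (
    "visual artifacts", "docx", "md", "notion", "canva", "best for skill",
)

# Line shape from the checklist: "- **Output preference:** <value>".
PREFERENCE_LINE = re.compile(r"- \*\*Output preference:\*\*\s*(.+)")


def read_output_preference(memory_text):
    """Hypothetical helper: return the stored value, or None if unset."""
    in_block = False
    for line in memory_text.splitlines():
        if line.startswith("## "):
            # Only lines under the Business context heading count.
            in_block = line.strip() == "## Business context"
            continue
        match = PREFERENCE_LINE.match(line) if in_block else None
        if match:
            value = match.group(1).strip().lower()
            # An unrecognized value is treated the same as no preference.
            return value if value in STORED_VALUES else None
    return None
```

Returning `None` for an unrecognized value is a design choice of this sketch:
a mistyped line degrades to "no preference" instead of stopping the run.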

## The default

**No stored preference, or "whichever fits the moment" → HTML artifact.**
Every skill this file governs defaults to rendering the document as a
house-style artifact and nothing else, unless the owner's stored preference
says otherwise, or a specific downstream mechanism requires a real file
regardless of preference (below).
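
The default and the connector fallback can be sketched together as one lookup.
The function `resolve_format`, the `"html"` label, the `connected` set, and the
notice wording are all hypothetical; only the stored values and the fallback
rule come from this file.

```python
def resolve_format(preference, connected=frozenset()):
    """Hypothetical helper: return (format, notice) for the courtesy copy.

    `connected` is an assumed set of connector names available this run.
    """
    if preference in ("docx", "md"):
        return preference, None
    if preference in ("notion", "canva"):
        if preference in connected:
            return preference, None
        # Connector missing: say so and fall back instead of blocking.
        name = preference.capitalize()
        return "html", f"{name} is not connected this run, using a page here."
    # None, "visual artifacts", and "best for skill" all land on the default.
    return "html", None
```

Every branch returns a format, so a missing connector produces a notice and
never an empty deliverable.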

## The override — when a real file is required regardless of preference

A stated preference for HTML never removes a file the *mechanism* requires;
it only removes files that existed purely as a courtesy format. Concretely:

- **E-signature routing** (DocuSign) needs an actual document to attach —
  produce it even if the preference is HTML-only, and say so in one line:
  *"This one still needs a real file for DocuSign — making the .docx for
  that, the page is still there to review first."*
- **A destination that only accepts a file** (a job board's upload field, a
  funder portal's submission format) works the same way: the destination's
  requirement wins, and the skill says so plainly, once.

This distinction is the whole point of this file: **preference decides the
courtesy copy; a genuine external requirement is never optional.**
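
One way to picture the split is a rough sketch where required files are added
on top of the courtesy copy. The name `plan_outputs`, the `(format, reason)`
pair shape, and the notice text are assumptions made for illustration.

```python
def plan_outputs(courtesy_format, requirements=()):
    """Hypothetical helper: return (formats to produce, one-line notices).

    `requirements` is an assumed list of (format, reason) pairs, for example
    ("docx", "DocuSign").
    """
    formats = [courtesy_format]  # The preference decides only this entry.
    notices = []
    for fmt, reason in requirements:
        if fmt not in formats:
            # Required file the preference did not cover: add it, say so once.
            formats.append(fmt)
            notices.append(f"This one still needs a .{fmt} file for {reason}.")
    return formats, notices


# HTML preference plus e-signature routing: the page and the file both ship.
print(plan_outputs("html", [("docx", "DocuSign")]))
```

When the preference already matches the required format, nothing is added and
there is nothing extra to tell the owner.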

## Skills this governs today

- `proposal-builder` — Step 5. DOCX and PDF are produced only when the
  preference calls for them; the HTML artifact is the default and always
  offered regardless.
- `job-post-builder` — the job post and interview guide follow the
  preference (both are typically pasted or read, not filed); the offer
  letter stays a real file by default because Phase 6 routes it to
  DocuSign — the override rule above, not an exception to it.

**Deliberately not touched:** `contract-review`'s redline DOCX (a lawyer
markup format the owner explicitly asks for, not a default),
`report-builder`/`report-pack`'s XLSX (a working data appendix, not a
stylistic document choice), and `grant-rfp-writer` (funder portals dictate the
submission format, not the owner). Applying a personal-taste preference to a file a
third party requires in a specific format would be the wrong fix.
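
This scope behaves like an allowlist, which a small sketch can make explicit.
The skill names come from this section; the document keys, the rule labels,
and `rule_for` are hypothetical.

```python
# Hypothetical rule labels.
FOLLOWS_PREFERENCE = "follows preference"
REAL_FILE = "real file (override)"
UNTOUCHED = "not governed"

# Assumed (skill, document) keys for the documents listed above.
RULES = {
    ("proposal-builder", "proposal"): FOLLOWS_PREFERENCE,
    ("job-post-builder", "job post"): FOLLOWS_PREFERENCE,
    ("job-post-builder", "interview guide"): FOLLOWS_PREFERENCE,
    # Phase 6 routes the offer letter to DocuSign.
    ("job-post-builder", "offer letter"): REAL_FILE,
}


def rule_for(skill, document):
    """Return the rule for a document; anything unlisted is left alone."""
    return RULES.get((skill, document), UNTOUCHED)
```

Because unlisted documents fall through to `UNTOUCHED`, the redline DOCX and
the report XLSX keep their formats without needing entries of their own.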

## If the preference is unset when a skill runs

Ask once, briefly, the same way any other missing-context gap gets handled:
*"Quick one — want this as a page here, a Word doc, a Notion or Canva page,
or does it depend?"*
Store the answer as the `Output preference` line in the `## Business context`
block so the question is never asked again. Do not block the deliverable on
the answer: if the owner is mid-task and would rather answer later, default to
the HTML artifact for this run.
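
A minimal sketch of that flow, using the `- **Output preference:** <value>`
line shape from the onboarding checklist, and assuming the memory text already
contains the `## Business context` heading and the owner's reply has already
been mapped to one of the stored values.
`apply_answer` is a hypothetical name.

```python
HEADING = "## Business context"
PREFIX = "- **Output preference:**"  # Line shape from onboard-checklist.md.


def apply_answer(memory_text, answer):
    """Hypothetical helper: return (value for this run, updated memory text)."""
    if answer is None:
        # Owner deferred: use the HTML default now and store nothing.
        return "visual artifacts", memory_text
    lines = memory_text.splitlines()
    start = lines.index(HEADING) + 1  # Assumes the heading exists.
    # The block runs until the next level-two heading or the end of the text.
    end = next(
        (i for i in range(start, len(lines)) if lines[i].startswith("## ")),
        len(lines),
    )
    # Drop any earlier preference line so the block holds exactly one.
    block = [
        line for line in lines[start:end]
        if not line.startswith(PREFIX)
    ]
    lines[start:end] = [f"{PREFIX} {answer}"] + block
    return answer, "\n".join(lines) + "\n"
```

Leaving memory unchanged on a deferred answer keeps the preference unset, so a
later run can still ask.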
