# Gmail inbox traps

Three things that will make a mail-reading skill confidently report something
wrong, or leak something it should not.

---

## Trap 1 — a label query by ID silently returns nothing

The Gmail connector's own documentation says label search takes label **IDs**,
not display names, and points at `list_labels` to fetch them. Following that
instruction returns an empty result.

Same inbox, same moment:

| Query | Threads returned |
|---|---|
| `label:Label_2` (the ID for "Leads") | **0** |
| `label:Leads` (the display name) | **201** |

`list_labels` reports that the label holds 219 messages, so the label is real and
populated. The ID form simply matches nothing, and it fails in the worst possible
way: no error, no warning, just an empty list that reads exactly like an empty
label. A skill that follows the documentation concludes there are no leads and
says so.

**The rule.** Query labels by **display name** — `label:Leads`, `label:AP`,
`label:Support`. Use `list_labels` to confirm the label exists and how many
messages it holds, then search by its name. Multi-word names take quotes:
`label:"Client work"`.
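
A minimal sketch of the quoting rule. The helper name `label_query` is
hypothetical, and it assumes display names contain no double quotes of their own.

```python
def label_query(display_name: str) -> str:
    """Build a label search term from a display name, not a label ID.

    Hypothetical helper. Assumes the name contains no double quotes.
    """
    # Multi-word names are quoted so the search treats them as one term.
    if any(ch.isspace() for ch in display_name):
        return f'label:"{display_name}"'
    return f"label:{display_name}"
```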

**Always cross-check an empty result.** If a label search returns nothing but
`list_labels` says the label has messages, the query is wrong, not the inbox.
Never report "no messages" on the strength of a single empty label search.
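
One way to make the cross-check hard to skip is to turn the contradiction into
an error. This sketch assumes `label_counts` is a name-to-message-count mapping
you build from the `list_labels` output, and that `search` wraps the connector's
search call. Both names, and `SuspectEmptyResult`, are hypothetical.

```python
from typing import Callable, Mapping


class SuspectEmptyResult(RuntimeError):
    """Hypothetical error: search found nothing in a populated label."""


def checked_label_search(
    name: str,
    label_counts: Mapping[str, int],  # assumed: built from list_labels output
    search: Callable[[str], list],    # assumed: wraps the connector's search
) -> list:
    # Confirm the label exists before searching for it.
    if name not in label_counts:
        raise LookupError(f"no label named {name!r}")

    # Search by display name, quoting multi-word names.
    query = f'label:"{name}"' if " " in name else f"label:{name}"
    threads = search(query)

    # Empty result plus a populated label means the query is wrong.
    if not threads and label_counts[name] > 0:
        raise SuspectEmptyResult(
            f"{query} returned nothing, but the label holds "
            f"{label_counts[name]} messages"
        )
    return threads
```

The check runs on the bare label query on purpose: once a date or sender filter
is added, an empty result from a populated label can be legitimate.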

## Trap 2 — the inbox is mostly machines, in two layers

Excluding the obvious storefront sender is not enough. In one inbox, the 201
inbound threads received over fourteen days split into two layers of noise:

- **layer one** was storefront and processor mail: order placed, payment
  received, payout sent, refund issued
- **layer two** was everything left after filtering layer one, and it was
  *still* noise: SaaS onboarding drips, product newsletters, ad-credit
  promotions, sign-in notifications, one-time password mail

Human correspondence was zero in that window. The real inquiries were all sitting
under the `Leads` label, not loose in the inbox.

**The rule.** Filter both layers before counting anything as inbound human mail:
first storefront and processor senders, then bulk and transactional senders
(`no-reply`, `noreply`, `notifications@`, `store+`, `learn@`, `ads-`, and the
like). If nothing survives, the honest answer is zero, reported plainly. Never
present a raw thread count as inquiry volume.
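
A rough sketch of the two-layer filter, working from the `From` header alone.
The storefront domains are placeholders, the function names are hypothetical,
and treating some markers as prefixes rather than substrings is an assumption.

```python
from email.utils import parseaddr

# Placeholder domains: replace with the real storefront and processor senders.
STOREFRONT_DOMAINS = {"storefront.example", "processor.example"}

# Assumption: these two can appear anywhere before the "@".
BULK_ANYWHERE = ("no-reply", "noreply")
# Assumption: these only count at the start of the address.
BULK_PREFIXES = ("notifications@", "store+", "learn@", "ads-")


def classify_sender(from_header: str) -> str:
    """Return 'storefront', 'bulk', or 'candidate' for one From header."""
    address = parseaddr(from_header)[1].lower()
    local, _, domain = address.rpartition("@")

    if domain in STOREFRONT_DOMAINS:  # layer one
        return "storefront"
    if address.startswith(BULK_PREFIXES) or any(m in local for m in BULK_ANYWHERE):
        return "bulk"  # layer two
    return "candidate"  # possibly human, still needs a look


def count_candidates(from_headers: list[str]) -> int:
    """Count what survives both layers. Zero is a valid answer."""
    return sum(classify_sender(h) == "candidate" for h in from_headers)
```

Prefix matching matters here: a plain substring test for `ads-` would also drop
an address that starts with `leads-`.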

## Trap 3 — never reproduce an authentication code

A live inbox contains authentication material. For example:

> *"Use the following one-time password (OTP) to sign in to your Zoho account.
> This OTP will be valid for 15 minutes… 0000000"*

Digests, morning briefs and triage summaries quote subjects and snippets. Any of
them can carry that code out of the inbox and into a chat transcript, a saved
file, or a Slack channel other people can read. A one-time code in a shared
channel is an account takeover waiting for someone to notice.

**The rule.** Authentication material never leaves the inbox. This covers
one-time passwords, verification and security codes, password-reset links,
magic sign-in links, API keys and tokens, and multi-factor prompts.

Classify these as handled and count them. Never quote the subject, never quote
the snippet, never include the body, never follow or reproduce the link. If one
must be named at all, name it by category alone:

```
Handled (14) — 6 newsletters, 5 platform notices, 3 sign-in and security codes
```
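
A sketch of how that line could be produced so that only category names and
counts reach the output. The keyword list is an assumption and is not
exhaustive; `categorize` and `handled_line` are hypothetical names.

```python
import re
from collections import Counter

AUTH_CATEGORY = "sign-in and security codes"

# Assumed keywords: a starting point, not a complete detector.
AUTH_PATTERN = re.compile(
    r"one[- ]time (password|code)|\bOTP\b|(verification|security) code"
    r"|password reset|reset your password|magic link|sign-in link"
    r"|api key|access token|(multi|two)-factor|\b(MFA|2FA)\b",
    re.IGNORECASE,
)


def categorize(subject: str, snippet: str, fallback: str) -> str:
    """Read the message text, return only a category name."""
    if AUTH_PATTERN.search(f"{subject} {snippet}"):
        return AUTH_CATEGORY
    return fallback


def handled_line(categories: list[str]) -> str:
    """Format the summary from category names alone, largest group first."""
    counts = Counter(categories)
    parts = ", ".join(f"{n} {name}" for name, n in counts.most_common())
    # \u2014 is the dash used in the sample line.
    return f"Handled ({len(categories)}) \u2014 {parts}"
```

Because `handled_line` never receives a subject, snippet or body, it has nothing
sensitive to quote.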

**The rule hardens as the output travels.** A code in the chat is bad; a code in a
Slack post or a saved document is worse, because it outlives the conversation
and reaches people who were never in it. Outward writes get the strictest
reading of this rule.
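
A possible last check before an outward write: compare the draft against the
messages already classified as authentication mail. The patterns for what counts
as a code, link or token are assumptions, and `leaks_auth_material` is a
hypothetical name. It is a backstop to the rule, not a replacement for it.

```python
import re

# Assumed shapes: any URL, a 4 to 8 digit code, or a long token-like string.
SECRET_PATTERN = re.compile(r"https?://\S+|\b\d{4,8}\b|[A-Za-z0-9_-]{20,}")


def leaks_auth_material(draft: str, auth_texts: list[str]) -> bool:
    """True if the draft repeats a code, link or token from auth mail.

    Returns only a boolean, so the check itself never echoes the secret.
    """
    for text in auth_texts:
        for match in SECRET_PATTERN.findall(text):
            # Drop sentence punctuation picked up at the end of a URL.
            if match.rstrip(".,;:)>") in draft:
                return True
    return False
```

If it returns `True`, hold the write and rebuild the draft from category counts.
An occasional false alarm on an unrelated number costs far less than a miss.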

Related: a payment-detail change email calls for the same caution but the
opposite handling. That is the wire-fraud case, handled separately in
`inbox-manager`: surface it loudly and undrafted rather than suppressing it. The
difference is that a fraudulent wire request is something the owner must *see*;
an OTP is something nobody but the owner should see. Loud versus silent, both
deliberate.
