# Personal data: what never leaves the source system

**Shared across the plugin.** Connected payroll, HR, tax, ledger, payments,
and support systems return more about a person than any deliverable needs.
The rule is the same in every skill: use a personal field to do the work, but
never reproduce it.

---

## Never reproduced, in any output

Not in chat, not in an HTML artifact, not in a Notion or Canva page, not in a
spreadsheet, not in a CRM note, not in a draft email, not in a log line:

- Social Security numbers, individual tax IDs, and national ID numbers. A
  business EIN on a 1099 is the one deliberate exception.
- Dates of birth.
- Home addresses of employees and contractors. A work location is fine.
- Full card numbers, CVVs, and expiry dates. The last four digits identify a
  card; nothing more is ever needed.
- Full bank account and routing numbers, for the business or for anyone it
  pays. The last four digits or the bank name is the limit.
- Government ID and passport images or numbers, and anything from an I-9.

Tool results can carry these fields: Gusto and QuickBooks Payroll employee
payloads carry DOB, SSN flags, and home addresses, and a vendor or card record
carries the full number. When a result carries one, the field is read for the
step that needs it and then dropped. It is not copied into working notes, not
echoed back to confirm, and not left in a rendered page.
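
A minimal sketch of that drop step, assuming the tool result arrives as nested
dicts and lists. It removes the never-reproduced fields and cuts card and bank
numbers to their last four digits. The field names, the `last_four` and
`redact` helpers, and the sample record are all hypothetical; real Gusto and
QuickBooks Payroll payloads may name these fields differently.

```python
from typing import Any

# Assumption: hypothetical field names, not taken from any real connector.
DROP = {
    "ssn", "individual_tax_id", "national_id", "date_of_birth",
    "home_address", "cvv", "card_expiry", "passport_number",
    "government_id", "i9",
}
LAST_FOUR = {"card_number", "account_number", "routing_number"}


def last_four(value: Any) -> str:
    """Keep only the last four digits; mask values of four or fewer fully."""
    digits = "".join(ch for ch in str(value) if ch.isdigit())
    if len(digits) <= 4:
        return "****"
    return "****" + digits[-4:]


def redact(payload: Any) -> Any:
    """Return a copy with DROP keys removed and LAST_FOUR values masked."""
    if isinstance(payload, dict):
        clean = {}
        for key, value in payload.items():
            name = str(key).lower()
            if name in DROP:
                continue  # never carried forward
            clean[key] = last_four(value) if name in LAST_FOUR else redact(value)
        return clean
    if isinstance(payload, list):
        return [redact(item) for item in payload]
    return payload


# Placeholder record for illustration only.
record = {
    "name": "Example Employee",
    "date_of_birth": "1900-01-01",
    "work_location": "Main office",
    "bank": {"name": "Example Bank", "account_number": "000123456789"},
}
safe = redact(record)
print(safe["bank"]["account_number"])  # prints ****6789
```

Matching on key names only catches fields the lists already know. It does not
catch a number pasted into a free-text memo, so it backs up the rule rather
than replacing it.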

---

## Kept to the output that needs it

- **Per-person pay** (rate, hours, gross, net, deductions) appears only in
  payroll and tax outputs: `payroll-prep`, `plan-payroll`,
  `tax-season-organizer`, and the journal lines in `month-end-prep`. It never
  appears in a brief, a pulse, a hiring output, or a customer-facing draft.
- **Medical, disability, leave-reason, and protected-class details** seen in
  a resume, a time-off request, or a ticket are not carried into any score,
  note, or output. `hiring-screener`'s fair-screening rules apply.
- **Customer contact details** go only where the skill's step sends them:
  the CRM of record, or the draft addressed to that customer. They never go
  into a shared channel post or an artifact meant for a wider audience.
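
These three rules can be sketched as one default-deny check, assuming each
output can be labeled with the skill producing it and its destination. The
skill names come from this file; the `Category` enum, the destination labels,
and the `may_include` helper are hypothetical.

```python
from enum import Enum


class Category(Enum):
    """Hypothetical labels for the three kinds of detail."""
    PAY = "per-person pay"
    SENSITIVE = "medical, disability, leave-reason, protected-class"
    CONTACT = "customer contact details"


# Assumption: the destination labels below are hypothetical.
PAY_ALLOWED = {
    ("payroll-prep", "payroll_output"),
    ("plan-payroll", "payroll_output"),
    ("tax-season-organizer", "tax_output"),
    ("month-end-prep", "journal_line"),
}
CONTACT_ALLOWED = {"crm_of_record", "draft_to_that_customer"}


def may_include(category: Category, skill: str, destination: str) -> bool:
    """Return True only for explicitly allowed combinations."""
    if category is Category.PAY:
        return (skill, destination) in PAY_ALLOWED
    if category is Category.CONTACT:
        return destination in CONTACT_ALLOWED
    # SENSITIVE details have no allowed destination.
    return False


print(may_include(Category.PAY, "month-end-prep", "journal_line"))  # True
print(may_include(Category.PAY, "month-end-prep", "brief"))  # False
```

Listing what is allowed, rather than what is barred, means a new skill or
destination stays closed until someone adds it on purpose.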

---

## When the owner asks for it anyway

Say that this plugin does not reproduce the field, and point them to the source
system, where it sits under its own access controls. One line, no lecture.

---

## Skills this governs first

`payroll-prep`, `plan-payroll`, `hiring-screener`, `tax-season-organizer`,
`ap-processor`, `ticket-deflector`, and `month-end-prep`. Every other skill
applies it the moment a connector returns one of the fields above.
