# QuickBooks report traps

**Connector-specific.** This file documents real behaviour of one connector;
it is a gotcha list, not a preference for or against QuickBooks
(`connector-neutrality.md`). For MYOB, NetSuite, and Xero the same
read-the-rows discipline almost certainly applies, but nothing here has been
verified against them.

Seven ways a QuickBooks tool will hand you a confident, wrong number. Every
skill that calls any QuickBooks tool (reports, aging, payroll) must apply every
rule here.

The theme: **a QuickBooks tool's convenience answer — a `summary` object, a
readiness flag — is not trustworthy when the rows say otherwise. Total the
rows yourself, and believe the call that returned rows.**

---

## Trap 1 — a constrained call reports its own subset as the whole book

Aging reports must be constrained or they overflow the output limit. But the
`summary` block on a constrained call is computed over **only the rows that came
back**, and it is not labelled as partial.

Measured on the same ledger, same day:

| Call | `summary.totalReceivables` | Customers | 91+ bucket |
|---|---|---|---|
| `top_n = 10` | USD 25,907.38 | 10 | USD 0 |
| no `top_n` | USD 37,054.65 | 20 | USD 467.00 |

The top-10 call understates receivables by 30% and reports the 91+ bucket as
empty. The one genuinely bad debt on the book, the customer the skill exists to
surface, disappears silently. Nothing in the response says it was truncated.

**The rule.** A constrained call answers "who are the biggest offenders," never
"what is the total." When a skill needs both a ranked list and a true total, it
takes two calls:

1. A constrained call for the names and the ranking.
2. A separate call for the total: the balance-sheet A/R or A/P line, which
   always covers the whole book and is always small enough to fit the output
   limit.

Never quote `summary.totalReceivables` or `summary.totalPayables` from a
constrained call. If only the constrained call is available, label the figure
"top N only" in the output and say so out loud.
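
A minimal sketch of the two-call rule. The helper `receivables_headline` and its
arguments are hypothetical, and the unconstrained USD 37,054.65 from the table
stands in for the whole-book total.

```python
from decimal import Decimal
from typing import Optional


def receivables_headline(top_total: Decimal, n: int,
                         book_total: Optional[Decimal]) -> str:
    """Hypothetical helper: word the A/R figure according to its source."""
    if book_total is None:
        # Only the constrained call is available, so label the figure partial.
        return f"USD {top_total:,.2f} (top {n} only)"
    # The whole-book figure is the headline; the top N is context.
    return f"USD {book_total:,.2f} total, top {n} hold USD {top_total:,.2f}"


top_10 = Decimal("25907.38")  # rows from the constrained call, totalled
book = Decimal("37054.65")    # unconstrained total from the table

print(receivables_headline(top_10, 10, book))
# USD 37,054.65 total, top 10 hold USD 25,907.38
print(receivables_headline(top_10, 10, None))
# USD 25,907.38 (top 10 only)
print(f"understated by {1 - top_10 / book:.0%}")
# understated by 30%
```

The helper has no path that prints the constrained figure without its label.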

---

## Trap 2 — the P&L summary reports expenses as zero

The profit-and-loss response carries a top-level summary that disagrees with its
own rows. For example:

- Rows: `Expenses` total `USD 984,590.63`
- Summary: `totalExpenses: 0`, `summaryBreakdown.expenses: 0`
- Summary: `grossProfit` equal to total income, `grossProfitMargin: 100`

`netIncome` is correct, because it is computed from the real expense figure. So
the error is invisible unless a skill reads `totalExpenses`, `grossProfit`, or
`grossProfitMargin` directly — and any skill that does will report a business
with no costs and a perfect margin.

**The rule.** Take income, expenses and COGS from the report rows, or from
`monthlyBreakdown`, which is also correct. Treat `totalExpenses`,
`summaryBreakdown.expenses`, `grossProfit` and `grossProfitMargin` on the
summary as unset. Only `netIncome` and `totalIncome` may be read from the
summary.

**Sanity check before publishing any margin figure:** a gross margin of exactly
100%, or a business showing zero expenses against real revenue, means this trap
fired. Recompute from the rows rather than reporting it.
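
A sketch of the rule and the sanity check together, assuming the report rows
have already been reduced to one total per section. The `section_totals` shape,
both helper names, and the round figures are made up for illustration; the
summary keys are the ones named above.

```python
from decimal import Decimal
from typing import Optional


def trusted_pnl(summary: dict, section_totals: dict) -> dict:
    """Hypothetical helper: costs from the rows, only netIncome from summary."""
    income = section_totals["Income"]
    cogs = section_totals.get("COGS", Decimal("0"))
    gross_profit = income - cogs
    return {
        "income": income,
        "expenses": section_totals["Expenses"],
        "gross_profit": gross_profit,
        # No income means no meaningful margin.
        "margin_pct": gross_profit / income * 100 if income else None,
        "net_income": summary["netIncome"],
    }


def suspicious(income: Decimal, expenses: Decimal,
               margin_pct: Optional[Decimal]) -> bool:
    """Hypothetical helper: the pre-publish sanity check."""
    return margin_pct == 100 or (income > 0 and expenses == 0)


# Illustrative figures, not from a real ledger.
summary = {"totalIncome": Decimal("1000"), "totalExpenses": Decimal("0"),
           "grossProfit": Decimal("1000"), "grossProfitMargin": Decimal("100"),
           "netIncome": Decimal("150")}
section_totals = {"Income": Decimal("1000"), "COGS": Decimal("400"),
                  "Expenses": Decimal("450")}

pnl = trusted_pnl(summary, section_totals)
print(suspicious(summary["totalIncome"], summary["totalExpenses"],
                 summary["grossProfitMargin"]))  # True
print(suspicious(pnl["income"], pnl["expenses"], pnl["margin_pct"]))  # False
print(f"{pnl['margin_pct']:.1f}%")  # 60.0%
```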

---

## Trap 3 — sales by customer double-counts parents

The sales-by-customer summary returns two rows for any customer with
sub-customers underneath it: a summary row for the parent, and a separate total
row carrying the same figure. The report's own top-customer list contains both.

Read naively, a customer appears twice in the ranking and every concentration
figure derived from it is overstated. This matters most where concentration is
reported to a board.

**The rule.** Drop rows whose metadata type marks them as a total before you
rank, sum, or compute concentration. Keep the parent summary row; it is the real
one. Sales-by-**product** is unaffected — it has no parent/child structure.
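
A minimal sketch of how much the duplicate row moves a concentration figure. The
rows are the sketch's own records with sample customers and amounts: `name` is
the customer a row belongs to, and `is_total` is true when the row's metadata
type marks it as a total. The sample list has no separate sub-customer rows.

```python
from collections import defaultdict
from decimal import Decimal


def concentration(rows: list) -> dict:
    """Hypothetical helper: each customer's share of the rows passed in."""
    by_name = defaultdict(Decimal)
    for row in rows:
        by_name[row["name"]] += row["amount"]
    total = sum(by_name.values())
    return {name: amount / total for name, amount in by_name.items()}


# Illustrative rows in the sketch's own shape.
rows = [
    {"name": "Parent Co", "amount": Decimal("600"), "is_total": False},
    {"name": "Parent Co", "amount": Decimal("600"), "is_total": True},
    {"name": "Other Co", "amount": Decimal("400"), "is_total": False},
]

# Drop total rows first; the parent summary row stays.
deduped = [row for row in rows if not row["is_total"]]

print(f"{concentration(rows)['Parent Co']:.0%}")     # 75%
print(f"{concentration(deduped)['Parent Co']:.0%}")  # 60%
```

Filtering on the row type, not on repeated amounts, keeps two unrelated
customers who happen to share a figure.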

---

## Trap 4 — sales by product ignores the dates you asked for

`qbo_accounting_get_sales_by_product_summary` accepts `startDate` and `endDate`
and then discards them. It always returns year-to-date, and it says so quietly:
the payload carries `"period": "This Year"` while the request asked for a
quarter.

Same call, two different ranges:

| Requested range | Returned |
|---|---|
| 2026-04-01 → 2026-06-30 | USD 36,587.65, 22 units, `period: "This Year"` |
| 2026-01-01 → 2026-01-31 | USD 36,587.65, 22 units, `period: "This Year"` |

Identical to the cent. The parameters do nothing.

This is worse than a wrong total, because it destroys every comparison built on
it. Ask for this quarter and last quarter and you get the same number twice, so
**every product's growth rate computes to exactly zero** and the trend reads as
flat no matter what actually happened. A "top and bottom performers this
quarter" section is silently a year-to-date list.

**The rule.** Never present this report as covering a period. Read `period` off
the payload and label the figures with what actually came back. When a skill
genuinely needs product revenue for a window — a quarterly review, a reorder
cycle, a price check — get it from a source that honours dates (the invoice
list, or Shopify's sales dataset for the online slice) and say which was used.
Never report period-over-period product growth from this call.
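
A sketch of both halves of the rule, using the two responses from the table.
`period` is the value read off the payload; the records holding it and the
helper names are the sketch's own.

```python
from decimal import Decimal
from typing import Optional


def label(record: dict) -> str:
    """Hypothetical helper: label with the period returned, not requested."""
    return f"USD {record['total']:,.2f} ({record['period']})"


def growth(current: dict, previous: dict) -> Optional[Decimal]:
    """Hypothetical helper: None when both payloads cover the same period."""
    if current["period"] == previous["period"]:
        return None
    return (current["total"] - previous["total"]) / previous["total"]


# The sketch's own records: the figure and period each call returned.
asked_q2 = {"total": Decimal("36587.65"), "period": "This Year"}
asked_jan = {"total": Decimal("36587.65"), "period": "This Year"}

# Unguarded, the two identical totals produce a false flat trend.
naive = (asked_q2["total"] - asked_jan["total"]) / asked_jan["total"]
print(naive == 0)                   # True
print(growth(asked_q2, asked_jan))  # None
print(label(asked_q2))              # USD 36,587.65 (This Year)
```

For this call the guard should return `None` every time, which is the cue to
switch to a source that honours dates.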

---

## Trap 5 — product detail covers a fraction of revenue

The same call returns one product, Wholesale Coffee, at USD 36,587.65. The P&L for
the same quarter reports USD 971,794.04 of income. **The product report covers 3.8%
of the business.** The rest is revenue booked without product detail — deposits,
journal entries, café takings — and it is invisible to every product-level view.

Nothing in the payload says so. `% of Sales` reads `100.0%`, because it means
100% of the rows returned, not 100% of the company.

**The rule.** Before reasoning from any product breakdown, total it and compare
against income for the same period. When the breakdown covers materially less
than the P&L, say what share it covers before the first conclusion:

> *"Product-level detail covers USD 36,588 of the quarter's USD 971,794 — about 4%.
> These rankings describe the wholesale line only, not the business."*

A margin analysis, a price recommendation, or a board-facing "top products"
section built on 4% of revenue while implying it describes the whole company is
the same error as a 100% gross margin, arriving by a different door.
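
A minimal sketch of the coverage check, reusing this trap's two figures. The
helper name and the 90% cut-off for "materially less" are assumptions, and in
real use both inputs should cover the same period.

```python
from decimal import Decimal
from typing import Optional


def coverage_note(product_totals: list, income: Decimal,
                  threshold: Decimal = Decimal("0.9")) -> Optional[str]:
    """Hypothetical helper: a caveat when product detail misses revenue.

    The 0.9 default is an assumption; income is assumed to be non-zero.
    """
    covered = sum(product_totals, Decimal("0"))
    # Divide by P&L income; `% of Sales` divides by the returned rows instead.
    share = covered / income
    if share >= threshold:
        return None
    return (f"Product-level detail covers USD {covered:,.0f} "
            f"of USD {income:,.0f}, about {share:.0%}.")


note = coverage_note([Decimal("36587.65")], Decimal("971794.04"))
print(note)
# Product-level detail covers USD 36,588 of USD 971,794, about 4%.
```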

---

## Trap 6 — the AP aging summary nets vendor credits into the buckets

`qbo_accounting_get_ap_aging_summary` subtracts a vendor's credits (credit
memos, overpayments, returns) inside the aging buckets instead of showing
them separately. A vendor with a large credit drags a whole bucket negative,
and the report's overdue total goes with it, for example to
**USD -10,976.21**. The detail call for the same day
(`qbo_accounting_get_ap_aging_detail`) lists every open bill and credit as
its own row with the right sign.

**The rule.** The summary is not a source for anything, including a
ranking: its per-vendor totals are already netted, so a vendor with USD 2.4M
overdue and a USD 1.5M credit ranks at USD 911k. For what is overdue, what is
due this week, what a vendor is owed, and who is owed the most, read the
detail report and total the rows yourself: bills by due date, credits kept
apart and reported as credits. Constrain the detail call (Trap 1): `due_before` for a
window, `vendor_name` for one vendor; the whole-book total is the balance
sheet's A/P line. A negative figure anywhere in a summary means this trap
fired; say the vendor holds a credit rather than reporting negative overdue
money.
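
A sketch of totalling the detail rows with credits kept apart. The row keys, the
sign convention (bills positive, credits negative), the dates, and Vendor B are
assumptions; Vendor A uses the rounded figures from the rule above.

```python
from collections import defaultdict
from datetime import date
from decimal import Decimal


def overdue_and_credits(rows: list, as_of: date) -> tuple:
    """Hypothetical helper: rank overdue bills, report credits separately."""
    overdue = defaultdict(Decimal)
    held_credits = defaultdict(Decimal)
    for row in rows:
        if row["amount"] < 0:
            # Assumption: credits are negative rows. Never net them off bills.
            held_credits[row["vendor"]] += -row["amount"]
        elif row["due"] < as_of:
            overdue[row["vendor"]] += row["amount"]
    ranking = sorted(overdue.items(), key=lambda kv: kv[1], reverse=True)
    return ranking, dict(held_credits)


# Illustrative rows; the keys are assumptions.
rows = [
    {"vendor": "Vendor A", "amount": Decimal("2400000"), "due": date(2026, 5, 1)},
    {"vendor": "Vendor A", "amount": Decimal("-1500000"), "due": date(2026, 5, 1)},
    {"vendor": "Vendor B", "amount": Decimal("1000000"), "due": date(2026, 6, 1)},
    {"vendor": "Vendor B", "amount": Decimal("50000"), "due": date(2026, 7, 15)},
]

ranking, held_credits = overdue_and_credits(rows, date(2026, 6, 30))
print([vendor for vendor, _ in ranking])  # ['Vendor A', 'Vendor B']
print(held_credits["Vendor A"])           # 1500000
```

Netted, Vendor A would show 900,000 and drop below Vendor B; read from the rows,
it stays first.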

This is the payables twin of `ap-processor`'s "a vendor total is a net figure"
rule, which applies the same reading to any aging source.

---

## Trap 7 — payroll readiness contradicts the employee list

`qbo_payroll_get_company_payroll_readiness` and `qbo_payroll_get_employees`
are answered from different places, and they disagree. Same company, same
minute:

| Call | Answer |
|---|---|
| `qbo_payroll_get_employees` | `total_count: 50` |
| `qbo_payroll_get_company_payroll_readiness` | `has_employees: false`, `run_payroll_ready: false` |

This is not thin data: fifty employees came back. The readiness tool is
reporting a state its sibling disproves. That is a different failure from a
payroll source that simply returns nothing, and `payroll-prep` treats the two
differently.

**The rule.** Read both calls. Take the roster from the employee list, since
it is the call that returned rows. Never stage a run while readiness says
not ready, whatever the list says. Give the owner both answers in one line
so the contradiction is on record, and raise it with the connector rather
than working around it.
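
A minimal sketch of the decision, using the three fields from the table. The
helper name and its return shape are hypothetical.

```python
def payroll_check(count: int, has_employees: bool, ready: bool) -> dict:
    """Hypothetical helper: headcount from the list, veto from readiness."""
    return {
        "headcount": count,
        # Readiness can always block a run.
        "may_stage_run": ready,
        # The two calls disagree about whether any employees exist.
        "contradiction": (count > 0) != has_employees,
        "owner_line": (f"Employee list: {count}. Readiness: "
                       f"has_employees={has_employees}, "
                       f"run_payroll_ready={ready}."),
    }


# total_count, has_employees and run_payroll_ready from the table.
result = payroll_check(50, False, False)
print(result["may_stage_run"], result["contradiction"])  # False True
print(result["owner_line"])
# Employee list: 50. Readiness: has_employees=False, run_payroll_ready=False.
```

An empty list paired with `has_employees: false` leaves `contradiction` false,
which keeps the returns-nothing case distinct from this trap.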

---

## Also worth knowing

**COGS may be empty even when costs exist.** Costs booked to an operating
expense account never reach `totalCogs`, so gross margin reads 100% while the
business plainly has costs. When `totalCogs` is 0 and expenses are not, say the
books have no cost-of-goods split rather than reporting a 100% margin.
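
A sketch of that check; the helper name, the message wording, and the figures
are made up for illustration.

```python
from decimal import Decimal


def gross_margin_text(income: Decimal, total_cogs: Decimal,
                      expenses: Decimal) -> str:
    """Hypothetical helper: report a margin only when COGS is split out."""
    if total_cogs == 0 and expenses != 0:
        return "The books have no cost-of-goods split."
    if income == 0:
        return "No income in the period."
    return f"Gross margin {(income - total_cogs) / income:.1%}"


# Illustrative figures, not from a real ledger.
print(gross_margin_text(Decimal("1000"), Decimal("0"), Decimal("850")))
# The books have no cost-of-goods split.
print(gross_margin_text(Decimal("1000"), Decimal("400"), Decimal("450")))
# Gross margin 60.0%
```

Pass `expenses` from the rows (Trap 2): with the summary's `totalExpenses: 0`,
the first branch would never fire.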

**The connector cannot write purchases.** Its write surface covers only the
sales side (invoices, estimates, customers, products, payment links, recurring
invoices) and payroll. There is no create-bill, create-vendor or
create-expense tool. A skill must never offer to enter a bill, create a vendor,
or record an expense in QuickBooks; it can only read them and stage the work
elsewhere.
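
One way a skill might enforce this is an allow-list checked before any offer to
write. The set mirrors the list above; its string labels and the helper name
are hypothetical, not connector tool names.

```python
# Hypothetical labels for the record types the connector can write.
WRITABLE = {"invoice", "estimate", "customer", "product", "payment link",
            "recurring invoice", "payroll"}


def write_route(record_type: str) -> str:
    """Hypothetical helper: anything not allow-listed is staged elsewhere."""
    return "quickbooks" if record_type in WRITABLE else "stage elsewhere"


print(write_route("invoice"))  # quickbooks
print(write_route("bill"))     # stage elsewhere
```

An allow-list fails safe: a record type nobody anticipated is staged, not offered.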
