# Tenant scope: a connected document store is not the owner's by default

**Shared across the plugin.** The failure this prevents: `grant-rfp-writer`
has no opportunity-feed connector and falls back to Google Drive, but the
Drive attached to the session belongs to a different company. The skill reads
another tenant's confidential project notes and treats them as the owner's
past performance. Nothing in the connector says whose Drive it is.

## The rules

1. **A document store (Google Drive, M365, Notion, Dropbox) is an input for
   the owner's own files only.** Before the first read, confirm it is theirs
   in one of two ways: the connected account's email domain or display name
   matches the `## Business context` block (website domain, business name),
   or the owner has named the folder or file in this session. If neither
   holds (for example, there is no business context yet, or the account does
   not match it), stop and ask in one line: "The Drive connected here looks
   like `<account>`; is that yours, or should I use an upload?" Read nothing
   until the owner answers.
2. **Search by name, never browse.** Every document-store query carries the
   business name, the program or project name, or the exact file name the
   owner gave. "Recent files" and unscoped folder listings are never a
   discovery path.
3. **A missing data connector never falls back to a document store.** A
   missing opportunity feed, CRM, or ledger means web research where a public
   source exists, an upload, or a question to the owner. It never means
   "look in Drive for something similar."
4. **Anything that came from a mismatched store is discarded, not
   summarised.** If a read already happened before the mismatch was noticed,
   say so, drop it from the working set, and do not carry any of it into a
   deliverable.
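
The four rules can be sketched as plain checks. This is a minimal sketch, not
the plugin's implementation: every type, function, and field name is
hypothetical, and exact (case-insensitive) matching on domain and name is an
assumption, since the rules do not define "matches."

```python
from dataclasses import dataclass
from typing import Optional


# Hypothetical types: these names are illustrative only.
@dataclass
class BusinessContext:
    name: str
    website_domain: str


@dataclass
class Account:
    email: str
    display_name: str


def _norm(text: str) -> str:
    """Lowercase and collapse whitespace."""
    return " ".join(text.lower().split())


def may_read(account: Account, ctx: Optional[BusinessContext],
             target: str, named_by_owner: set) -> bool:
    """Rule 1: allow a read only if ownership is confirmed."""
    if target in named_by_owner:
        return True  # the owner named this folder or file in the session
    if ctx is None:
        return False  # no business context yet: stop and ask
    # Assumption: exact match only; empty values never count as a match.
    domain = _norm(account.email.rpartition("@")[2])
    name = _norm(account.display_name)
    domain_ok = bool(domain) and domain == _norm(ctx.website_domain)
    name_ok = bool(name) and name == _norm(ctx.name)
    return domain_ok or name_ok


def scoped_query(anchor: str, extra_terms: str = "") -> str:
    """Rule 2: refuse a query with no business, project, or file name."""
    if not anchor.strip():
        raise ValueError("unscoped document-store query")
    return f"{anchor.strip()} {extra_terms.strip()}".strip()


def fallbacks(public_source_exists: bool) -> list:
    """Rule 3: options when a data connector is missing (never a store)."""
    options = ["web research"] if public_source_exists else []
    return options + ["upload", "ask the owner"]


def discard_mismatched(working_set: list, mismatched: set) -> tuple:
    """Rule 4: return the kept items and how many were dropped."""
    # Assumption: each item is a dict tagged with its source account.
    kept = [item for item in working_set if item["account"] not in mismatched]
    return kept, len(working_set) - len(kept)
```

`discard_mismatched` returns only a count of what it dropped, so the skill can
tell the owner that a read happened without keeping the content around to
summarise.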

## Skills this governs first

`grant-rfp-writer` comes first (it reads past submissions from Drive or M365).
The same four rules are linked at the first read in `proposal-builder`,
`contract-review`, `job-post-builder`, `hiring-screener`, `inbox-manager`,
`speed-to-lead`, `outreach-composer`, and `invoice-chase`. A mailbox is a
document store for this purpose: a connected Gmail or Microsoft 365 mailbox
counts as the owner's only once its address matches the business context or
the owner names it.
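
A minimal sketch of the mailbox check, assuming "matches" means that the
address's domain equals the website domain in the business context. The
function and its parameters are hypothetical.

```python
from email.utils import parseaddr
from typing import Iterable, Optional


# Hypothetical helper: not part of any Gmail or Microsoft 365 API.
def mailbox_is_owners(mailbox: str, website_domain: Optional[str],
                      named_by_owner: Iterable[str] = ()) -> bool:
    # parseaddr accepts both "Name <user@host>" and a bare address.
    address = parseaddr(mailbox)[1].lower()
    if "@" not in address:
        return False  # no usable address: ask instead of reading
    if address in {named.lower() for named in named_by_owner}:
        return True  # the owner named this mailbox
    if not website_domain:
        return False  # no business context to compare against
    # Assumption: whole-domain equality, so lookalike suffixes do not pass.
    return address.rpartition("@")[2] == website_domain.lower()
```

Under this assumption, an address on a shared provider domain such as
`gmail.com` does not match the website domain, so it passes only when the
owner names it.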
