# Voice Profile

**Shared across the plugin.** The owner's writing voice, learned once from real samples and reused by every skill that writes anything in their name.

**Read this file before writing on the owner's behalf.** If a profile exists under Profiles at the bottom of this file, use it. Rebuilding it every run wastes the owner's time and lets the voice drift between skills, which owners notice immediately.

Skills that read this file:

| Skill | Writes |
|---|---|
| `outreach-composer` | Prospect outreach and follow-up sequences |
| `speed-to-lead` | Instant replies to inbound inquiries |
| `invoice-chase` | Overdue-invoice reminders |
| `review-reputation` | Public review responses and win-back offers |
| `inbox-manager` | Email replies and drafts |
| `social-content-engine` | Post captions and copy |
| `ticket-deflector` | Customer service replies |
| `hiring-screener` | Candidate responses and rejections |
| `grant-rfp-writer` | Cover letters and application prose |
| `inventory-planner` | Vendor emails and PO cover notes |
| `lead-triage` | Follow-up drafts |

**A correction made here fixes all of them.** That is the point of sharing the file: an owner who strikes "just following up" once should never see it again from any skill.

Reference this file from a SKILL.md by relative path: `../../shared/voice-profile.md`
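
A quick sketch of how that relative path resolves. A SKILL.md such as `skills/invoice-chase/SKILL.md` sits two directories below the plugin root; the helper name `profile_path` is illustrative.

```python
import posixpath

RELATIVE = "../../shared/voice-profile.md"


def profile_path(skill_md):
    """Resolve the shared profile relative to the folder holding a SKILL.md."""
    return posixpath.normpath(posixpath.join(posixpath.dirname(skill_md), RELATIVE))


# Layout: <plugin>/skills/<skill name>/SKILL.md
print(profile_path("small-business/skills/invoice-chase/SKILL.md"))
# small-business/shared/voice-profile.md
```

A skill nested at a different depth would need a different number of `../` segments.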

---

## How to build one

**Sources, best first:**

1. The owner's sent mail to customers and prospects, 15 to 30 messages. Nothing else comes close.
2. Logged CRM emails and notes
3. The owner's website, newsletter, or social posts
4. Three examples the owner pastes in and says they were happy with

**What to extract.** Be specific enough to imitate. "Friendly and professional" is useless; it describes every business email ever written.

| Trait | What to capture |
|---|---|
| Greeting | The exact form. "Hi Dana," vs "Dana —" vs "Good morning Dana," |
| Sign-off | Exact, including whether the name is full or first only |
| Sentence length | Average word count, and whether sentences run long or clipped |
| Contractions | Whether they write "I'll" or "I will" |
| Exclamation marks | Frequency. Some owners use one per email; some never do |
| Directness | Whether they get to the ask in line 2 or line 6 |
| Product language | What they call their own service, in their words |
| Regionalisms | Local phrasing, trade slang, anything characteristic |
| Formality | Whether they use first names immediately, titles, or neither |
| Never-dos | Common business words and structures absent from every sample |

**The never-dos matter most.** If an owner has never once written "circle back," "reach out to see if," or "hope this finds you well," those phrases are instant tells that someone else wrote the message.
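
Some of these traits can be counted rather than eyeballed. A minimal sketch, assuming plain-text emails where the first line is the greeting and the last line is the sign-off. The function name `measure_voice`, the punctuation-based sentence split, and the contraction pattern are all assumptions made for illustration.

```python
import re
from collections import Counter

# Stock phrases to test for absence; extend this list as needed.
STOCK_PHRASES = ["circle back", "reach out to see if", "hope this finds you well"]


def measure_voice(emails, candidates=STOCK_PHRASES):
    """Count the measurable traits across a list of sent emails."""
    if not emails:
        raise ValueError("no samples: ask the owner for three emails")
    signoffs, lengths = Counter(), []
    contractions = exclamations = 0
    for email in emails:
        lines = [line.strip() for line in email.splitlines() if line.strip()]
        signoffs[lines[-1]] += 1          # assumed: last line is the sign-off
        body = " ".join(lines[1:-1])      # assumed: first line is the greeting
        # Rough split: a sentence ends at ., ! or ? followed by whitespace.
        for sentence in re.split(r"(?<=[.!?])\s+", body):
            if sentence.split():
                lengths.append(len(sentence.split()))
        # "'s" is skipped because it is often a possessive, not a contraction.
        contractions += len(re.findall(r"\b\w+['\u2019](?:ll|ve|re|d|m|t)\b", body))
        exclamations += email.count("!")
    # Collapse line breaks so a phrase wrapped across lines still matches.
    corpus = " ".join(" ".join(email.split()) for email in emails).lower()
    return {
        "sign_off": signoffs.most_common(1)[0][0],
        "avg_words": sum(lengths) / len(lengths) if lengths else 0.0,
        "contractions": contractions,
        "exclamations": exclamations,
        "never_uses": [p for p in candidates if p.lower() not in corpus],
    }
```

Counts cover only part of the table. Product language, regionalisms, and formality still need someone to read the emails.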

---

## Profile format

```
## Voice profile — <owner name>
Built:    <date>  ·  Sources: <n> sent emails, <other sources>
Updated:  <date> — <what changed>

Greeting:      <exact form>
Sign-off:      <exact form>
Sentences:     <short/medium/long>, average <n> words
Contractions:  <yes/no>
Exclamations:  <never | rare | frequent>
Ask timing:    <line number where the ask typically lands>
Calls it:      <what they call their own product or service>
Formality:     <description>

Characteristic phrases:
  <phrases they actually use, verbatim>

Never uses:
  <phrases absent from every sample>

Sample, verbatim:
  <one real short email of theirs, as a reference point>
```
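
The format is regular enough to read mechanically: unindented lines start a field, and indented lines belong to the field above them. One possible reader, as a sketch; the name `parse_profile` and the choice to store every field as a list are assumptions, not part of the format.

```python
def parse_profile(text):
    """Map each field name to a list of its lines (hypothetical helper)."""
    profile, key = {}, None
    for line in text.splitlines():
        if not line.strip() or line.startswith("## "):
            continue  # skip blank lines and the profile heading
        if line[0].isspace():
            if key is not None:
                profile[key].append(line.strip())  # indented: part of current field
            continue
        key, _, value = line.partition(":")  # split at the first colon only
        profile.setdefault(key, [])          # a repeated field keeps accumulating
        if value.strip():
            profile[key].append(value.strip())
    return profile


fields = parse_profile("Contractions:  yes\n\nNever uses:\n  circle back\n  touch base\n")
print(fields["Never uses"])
# ['circle back', 'touch base']
```

Because the split happens at the first colon, `Sources` stays inside the value of `Built` rather than becoming its own field.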

---

## Worked example

```
## Voice profile — Ray Okonkwo, Okonkwo Mechanical
Built:    2026-07-27  ·  Sources: 22 sent emails, website
Updated:  2026-07-27 — initial

Greeting:      "Hi <first name>," — always first name, always comma
Sign-off:      "Thanks, Ray" — never "Best," never full name
Sentences:     Short. Average 11 words. Often fragments.
Contractions:  Yes, consistently. "I'll," "we've," "don't"
Exclamations:  Rare — 2 in 22 emails, both about finished jobs
Ask timing:    Line 2 or 3. He gets to the point fast.
Calls it:      "the work," "the job," "a service plan" — never "solutions"
Formality:     First names immediately, no titles, no corporate register

Characteristic phrases:
  "Happy to swing by"
  "Let me know what works"
  "No rush on this"
  "Straight answer:"

Never uses:
  "reach out"  ·  "circle back"  ·  "touch base"  ·  "hope this finds you well"
  "I wanted to"  ·  "excited to"  ·  "leverage"  ·  "solutions"
  Any sentence over about 25 words

Sample, verbatim:
  Hi Dana,
  Straight answer: yes, we can cover all six buildings on one plan. It'd
  actually be cheaper than the two you have now.
  Happy to swing by Thursday and walk through it. Let me know what works.
  Thanks, Ray
```

Anyone reading that profile can write as Ray. That is the bar.
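
Parts of Ray's profile can also be checked against a draft before he sees it. A minimal sketch: the phrases, sign-off, and 25-word limit come from his profile, while the name `check_draft` and the first-line greeting, last-line sign-off layout are assumptions.

```python
import re

NEVER = ["reach out", "circle back", "touch base", "hope this finds you well",
         "I wanted to", "excited to", "leverage", "solutions"]


def check_draft(draft, never=NEVER, sign_off="Thanks, Ray", max_words=25):
    """Return a list of ways the draft breaks the profile (empty if none found)."""
    lines = [line.strip() for line in draft.splitlines() if line.strip()]
    body = " ".join(lines[1:-1])  # assumed: greeting first, sign-off last
    problems = []
    for phrase in never:
        # Case-insensitive match on whole words only.
        if re.search(rf"\b{re.escape(phrase)}\b", body, re.IGNORECASE):
            problems.append(f"never uses: {phrase}")
    for sentence in re.split(r"(?<=[.!?])\s+", body):
        if len(sentence.split()) > max_words:
            problems.append(f"sentence over {max_words} words")
    if not lines or lines[-1] != sign_off:
        problems.append("wrong sign-off")
    return problems


print(check_draft("Hi Dana,\nI wanted to touch base about the job.\nBest, Ray"))
# ['never uses: touch base', 'never uses: I wanted to', 'wrong sign-off']
```

An empty result only means the draft avoids the obvious tells. It does not mean the draft sounds like Ray.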

---

## Keeping it current

**Every owner edit is a signal.** When the owner changes a draft, ask why and record the reason. A correction made once should never need making twice.

Append to the `Updated` field rather than overwriting it, so the reasoning stays visible:

```
Updated: 2026-08-14 — cut "Just following up" from follow-ups. Ray: "sounds
         like I'm nagging." Replaced with a specific reason each time.
```
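
One way to append without overwriting, sketched for the text of a single profile. It assumes each correction gets its own `Updated:` line and that wrapped notes are indented; the name `append_update` is hypothetical.

```python
def append_update(profile, date, note):
    """Insert a new Updated entry after the last one, keeping all earlier entries."""
    lines = profile.splitlines()
    last = max(i for i, line in enumerate(lines) if line.startswith("Updated:"))
    end = last + 1
    # Step past indented continuation lines so a wrapped note is not split.
    while end < len(lines) and lines[end].startswith(" ") and lines[end].strip():
        end += 1
    # \u2014 is the dash the profile format puts between date and note.
    lines.insert(end, f"Updated:  {date} \u2014 {note}")
    return "\n".join(lines) + "\n"
```

If the correction bans a phrase, it likely belongs under `Never uses` as well, since that list is where a skill looks for phrases to avoid.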

---

## When there is no sample

Say so plainly and ask the owner for three emails they were happy with. Do not guess.

A guessed voice produces exactly the generic copy the owner came here to avoid, and the first draft is where the owner's trust is won or lost.
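
Checking whether a real profile exists has one trap: the format template and the worked example use the same heading as a saved profile. A small sketch that looks only below the Profiles heading; the name `saved_profiles` is hypothetical, and it assumes saved profiles keep the heading from the format.

```python
def saved_profiles(markdown):
    """Return headings of profiles saved under the Profiles section."""
    lines = [line.rstrip() for line in markdown.splitlines()]
    if "## Profiles" not in lines:
        return []
    start = lines.index("## Profiles")
    # Headings above this point belong to the template and the worked example.
    return [line for line in lines[start + 1:] if line.startswith("## Voice profile")]
```

An empty list means nothing has been saved yet: build from real samples, or ask for the three emails. Ray's example is never a fallback voice.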

---

## Profiles

*No profile built yet. The first one gets written here.*
